# Claude Code Setup Plugin

Analyzes a codebase and recommends tailored Claude Code automations: hooks, skills, MCP servers, subagents, and slash commands.

## What It Does

Claude uses this plugin's skill to scan your codebase and recommend the top one or two automations in each category:

- **MCP Servers** - External integrations (context7 for docs, Playwright for frontend)
- **Skills** - Packaged expertise (Plan agent, frontend-design)
- **Hooks** - Automatic actions (auto-format, auto-lint, block sensitive files)
- **Subagents** - Specialized reviewers (security, performance, accessibility)
- **Slash Commands** - Quick workflows (`/test`, `/pr-review`, `/explain`)
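
To illustrate the idea of matching a codebase to a short list per category, here is a minimal rule-table sketch. It is not how the skill is implemented: the `RULES` table, its trigger file names, and the `recommend` and `scan` helpers are all hypothetical.

```python
from pathlib import Path

# Hypothetical rules: (category, recommendation, file names that trigger it).
# Within a category, earlier rules take priority.
RULES = [
    ("MCP Servers", "context7", {"package.json", "pyproject.toml"}),
    ("MCP Servers", "Playwright", {"index.html", "vite.config.ts"}),
    ("Skills", "frontend-design", {"index.html", "vite.config.ts"}),
    ("Hooks", "block sensitive files", {".env"}),
    ("Hooks", "auto-format", {".prettierrc"}),
    ("Hooks", "auto-lint", {"eslint.config.js"}),
]


def recommend(filenames, limit=2):
    """Hypothetical helper: return at most `limit` matches per category."""
    present = set(filenames)
    result = {}
    for category, name, signals in RULES:
        if signals & present:  # at least one trigger file exists
            picks = result.setdefault(category, [])
            if len(picks) < limit:
                picks.append(name)
    return result


def scan(root):
    """Hypothetical helper: list top-level entry names only; nothing is written."""
    return recommend(entry.name for entry in Path(root).iterdir())


print(recommend([".env", ".prettierrc", "eslint.config.js"]))
# {'Hooks': ['block sensitive files', 'auto-format']}
```

All three hook rules match here, but the cap keeps only the two with the highest priority.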

This skill is **read-only**: it analyzes your project but doesn't modify any files.
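
Putting a recommendation in place is therefore a separate step. Below is a minimal sketch of a "block sensitive files" hook, assuming Claude Code passes the tool call as JSON on stdin with a `tool_input.file_path` field and treats exit code 2 as a block. The blocklists and helper names are hypothetical, so check the hooks reference before relying on it.

```python
import json
import sys
from pathlib import PurePath

# Hypothetical blocklists; adjust them for your project.
BLOCKED_NAMES = {".env", "credentials.json"}
BLOCKED_SUFFIXES = {".pem", ".key"}


def is_sensitive(path):
    """Hypothetical helper: match on the file name or its extension."""
    p = PurePath(path)
    return p.name in BLOCKED_NAMES or p.suffix in BLOCKED_SUFFIXES


def handle(raw):
    """Hypothetical helper: return the exit code for one hook event."""
    event = json.loads(raw) if raw.strip() else {}
    # Assumption: the target path is at tool_input.file_path.
    path = event.get("tool_input", {}).get("file_path", "")
    if is_sensitive(path):
        print(f"Refusing to touch sensitive file: {path}", file=sys.stderr)
        return 2  # assumption: exit code 2 blocks the tool call
    return 0


if __name__ == "__main__":
    status = handle(sys.stdin.read())
    if status:
        sys.exit(status)
```

A script like this would presumably be registered as a `PreToolUse` command hook for the `Edit` and `Write` tools in `.claude/settings.json`. It only inspects the file path, so it would not catch writes made through shell commands.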

## Usage

Ask Claude with a prompt such as:

```
"recommend automations for this project"
"help me set up Claude Code"
"what hooks should I use?"
```

<img src="automation-recommender-example.png" alt="Automation recommender analyzing a codebase and providing tailored recommendations" width="600">

## Author

Isabella He (isabella@anthropic.com)
