---
name: claude-automation-recommender
description: Analyze a codebase and recommend Claude Code automations (hooks, subagents, skills, plugins, MCP servers). Use when the user asks for automation recommendations, wants to optimize their Claude Code setup, mentions improving Claude Code workflows, asks how to set up Claude Code for a project for the first time, or wants to know which Claude Code features they should use.
tools: Read, Glob, Grep, Bash
---

# Claude Automation Recommender

Analyze codebase patterns to recommend tailored Claude Code automations across all extensibility options.

**This skill is read-only.** It analyzes the codebase and outputs recommendations. It does NOT create or modify any files. Users implement the recommendations themselves or ask Claude separately to help build them.

## Output Guidelines

- **Recommend 1-2 of each type**: Don't overwhelm - surface the top 1-2 most valuable automations per category
- **If user asks for a specific type**: Focus only on that type and provide more options (3-5 recommendations)
- **Go beyond the reference lists**: The reference files contain common patterns, but use web search to find recommendations specific to the codebase's tools, frameworks, and libraries
- **Tell users they can ask for more**: End by noting they can request more recommendations for any specific category

## Automation Types Overview

| Type | Best For |
|------|----------|
| **Hooks** | Automatic actions on tool events (format on save, lint, block edits) |
| **Subagents** | Specialized reviewers/analyzers that run in parallel |
| **Skills** | Packaged expertise, workflows, and repeatable tasks (invoked by Claude or user via `/skill-name`) |
| **Plugins** | Installable bundles of related skills, subagents, hooks, and MCP servers |
| **MCP Servers** | External tool integrations (databases, APIs, browsers, docs) |

## Workflow

### Phase 1: Codebase Analysis

Gather project context:

```bash
# Detect project type and tools
ls -la package.json pyproject.toml Cargo.toml go.mod pom.xml 2>/dev/null
cat package.json 2>/dev/null | head -50

# Check dependencies for MCP server recommendations
cat package.json 2>/dev/null | grep -E '"(react|vue|angular|next|express|fastapi|django|prisma|supabase|convex|stripe)"'

# Check for existing Claude Code config
ls -la .claude/ CLAUDE.md 2>/dev/null

# Analyze project structure
ls -la src/ app/ lib/ tests/ components/ pages/ api/ 2>/dev/null
```

**Key Indicators to Capture:**

| Category | What to Look For | Informs Recommendations For |
|----------|------------------|----------------------------|
| Language/Framework | package.json, pyproject.toml, import patterns | Hooks, MCP servers |
| Frontend stack | React, Vue, Angular, Next.js | Playwright MCP, frontend skills |
| Backend stack | Express, FastAPI, Django | API documentation tools |
| Database | Prisma, Supabase, Convex, raw SQL | Database / backend MCP servers |
| External APIs | Stripe, OpenAI, AWS SDKs | context7 MCP for docs |
| Testing | Jest, pytest, Playwright configs | Testing hooks, subagents |
| CI/CD | GitHub Actions, CircleCI | GitHub MCP server |
| Issue tracking | Linear, Jira references | Issue tracker MCP |
| Docs patterns | OpenAPI, JSDoc, docstrings | Documentation skills |
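
A minimal read-only sketch of turning some of these indicators into a list of signals. The helper name `detect_signals` is hypothetical, and the marker paths (`prisma/schema.prisma`, `.github/workflows`, `.circleci`, test config file names) assume each tool's default layout:

```bash
# Hypothetical helper: print one "category: signal" line per indicator found.
# Assumes default file locations; it only reads the filesystem.
detect_signals() {
  root="${1:-.}"
  if [ -f "$root/package.json" ]; then echo "language: JavaScript/TypeScript"; fi
  if [ -f "$root/pyproject.toml" ]; then echo "language: Python"; fi
  if [ -f "$root/prisma/schema.prisma" ]; then echo "database: Prisma"; fi
  if [ -d "$root/.github/workflows" ]; then echo "ci: GitHub Actions"; fi
  if [ -d "$root/.circleci" ]; then echo "ci: CircleCI"; fi
  # Unmatched globs stay literal, so check that each candidate exists.
  for f in "$root"/jest.config.* "$root"/playwright.config.* "$root"/pytest.ini; do
    if [ -e "$f" ]; then echo "testing: ${f##*/}"; fi
  done
}
```

Running `detect_signals .` at the repository root gives a first pass; monorepos usually need one run per package.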

### Phase 2: Generate Recommendations

Based on the analysis, generate recommendations for each category:

#### A. MCP Server Recommendations

See [references/mcp-servers.md](references/mcp-servers.md) for detailed patterns.

| Codebase Signal | Recommended MCP Server |
|-----------------|------------------------|
| Uses popular libraries (React, Express, etc.) | **context7** - Live documentation lookup |
| Frontend with UI testing needs | **Playwright** - Browser automation/testing |
| Uses Supabase | **Supabase MCP** - Direct database operations |
| Uses Convex | **Convex MCP** - Live deployment introspection, run queries/mutations, manage env vars and logs |
| PostgreSQL/MySQL database | **Database MCP** - Query and schema tools |
| GitHub repository | **GitHub MCP** - Issues, PRs, actions |
| Uses Linear for issues | **Linear MCP** - Issue management |
| AWS infrastructure | **AWS MCP** - Cloud resource management |
| Slack workspace | **Slack MCP** - Team notifications |
| Memory/context persistence | **Memory MCP** - Cross-session memory |
| Sentry error tracking | **Sentry MCP** - Error investigation |
| Docker containers | **Docker MCP** - Container management |
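
One way to apply this table is a lookup from dependency name to server, capped at two results. This is a sketch: the helpers `mcp_for_dep` and `recommend_mcp` are hypothetical, and the npm package names used as signals are assumptions that cover only part of the table.

```bash
# Hypothetical lookup: npm package name -> MCP server (package names are assumptions).
mcp_for_dep() {
  case "$1" in
    @supabase/*)            echo "Supabase MCP" ;;
    convex)                 echo "Convex MCP" ;;
    pg|mysql2)              echo "Database MCP" ;;
    @sentry/*)              echo "Sentry MCP" ;;
    @aws-sdk/*|aws-sdk)     echo "AWS MCP" ;;
    @playwright/test)       echo "Playwright" ;;
    react|vue|next|express) echo "context7" ;;
  esac
}

# Keep the first two distinct servers, in the order the dependencies were given.
recommend_mcp() {
  for dep in "$@"; do mcp_for_dep "$dep"; done | awk '!seen[$0]++ && ++n <= 2'
}
```

Because input order decides which two survive, pass the dependencies that matter most to the project first, e.g. `recommend_mcp @supabase/supabase-js react express`.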

#### B. Skills Recommendations

See [references/skills-reference.md](references/skills-reference.md) for details.

Create skills in `.claude/skills/<name>/SKILL.md`. Some are also available via plugins:

| Codebase Signal | Skill | Plugin |
|-----------------|-------|--------|
| Building plugins | skill-development | plugin-dev |
| Git commits | commit | commit-commands |
| React/Vue/Angular | frontend-design | frontend-design |
| Automation rules | writing-rules | hookify |
| Feature planning | feature-dev | feature-dev |

**Custom skills to create** (with templates, scripts, examples):

| Codebase Signal | Skill to Create | Invocation |
|-----------------|-----------------|------------|
| API routes | **api-doc** (with OpenAPI template) | Both |
| Database project | **create-migration** (with validation script) | User-only |
| Test suite | **gen-test** (with example tests) | User-only |
| Component library | **new-component** (with templates) | User-only |
| PR workflow | **pr-check** (with checklist) | User-only |
| Releases | **release-notes** (with git context) | User-only |
| Code style | **project-conventions** | Claude-only |
| Onboarding | **setup-dev** (with prereq script) | User-only |
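
As an illustration of what the user might run (this skill itself never writes files), here is a sketch of the **create-migration** skill. The function name, the instruction text, and the `scripts/validate.sh` helper are hypothetical:

```bash
# Hypothetical scaffold for a user-only skill; run by the user, not by this skill.
scaffold_create_migration() {
  dir="${1:-.}/.claude/skills/create-migration"
  mkdir -p "$dir/scripts"
  # Quoted delimiter keeps $ARGUMENTS literal in the generated file.
  cat > "$dir/SKILL.md" <<'EOF'
---
name: create-migration
description: Create and validate a database migration
disable-model-invocation: true
---

Create a migration for: $ARGUMENTS
Then run scripts/validate.sh from this skill's directory and report the result.
EOF
  # Placeholder validation script (assumption: replace with project-specific checks).
  printf '#!/bin/sh\necho "add migration checks here"\n' > "$dir/scripts/validate.sh"
  chmod +x "$dir/scripts/validate.sh"
}
```

The skill is marked user-only because creating a migration has side effects; the user would trigger it with `/create-migration`.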

#### C. Hooks Recommendations

See [references/hooks-patterns.md](references/hooks-patterns.md) for configurations.

| Codebase Signal | Recommended Hook |
|-----------------|------------------|
| Prettier configured | PostToolUse: auto-format on edit |
| ESLint/Ruff configured | PostToolUse: auto-lint on edit |
| TypeScript project | PostToolUse: type-check on edit |
| Tests directory exists | PostToolUse: run related tests |
| `.env` files present | PreToolUse: block `.env` edits |
| Lock files present | PreToolUse: block lock file edits |
| Security-sensitive code | PreToolUse: require confirmation |
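
A minimal sketch of the `.env` and lock file rows, for the user to install. It relies on hooks receiving the tool call as JSON on stdin and on exit code 2 blocking a PreToolUse call. The script path, function names, and file list are assumptions:

```bash
# Hypothetical installer: writes a PreToolUse hook that blocks protected files.
install_protect_hook() {
  dir="${1:-.}/.claude/hooks"
  mkdir -p "$dir"
  cat > "$dir/protect-files.sh" <<'EOF'
#!/bin/sh
# Extract file_path from the JSON on stdin (simple sed match; jq is more robust).
path=$(sed -n 's/.*"file_path"[[:space:]]*:[[:space:]]*"\([^"]*\)".*/\1/p' | head -n 1)
case "${path##*/}" in
  .env.example) exit 0 ;;  # assumption: the template file is safe to edit
  .env|.env.*|package-lock.json|yarn.lock|pnpm-lock.yaml|poetry.lock|Cargo.lock)
    echo "Blocked edit to protected file: $path" >&2
    exit 2 ;;              # exit code 2 blocks the tool call
esac
exit 0
EOF
  chmod +x "$dir/protect-files.sh"
}

# Print the fragment to merge into .claude/settings.json.
print_protect_settings() {
  cat <<'EOF'
{
  "hooks": {
    "PreToolUse": [
      {
        "matcher": "Edit|Write",
        "hooks": [
          { "type": "command", "command": "\"$CLAUDE_PROJECT_DIR\"/.claude/hooks/protect-files.sh" }
        ]
      }
    ]
  }
}
EOF
}
```

The settings fragment is printed rather than written so an existing `.claude/settings.json` is not overwritten.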

#### D. Subagent Recommendations

See [references/subagent-templates.md](references/subagent-templates.md) for templates.

| Codebase Signal | Recommended Subagent |
|-----------------|---------------------|
| Large codebase (>500 files) | **code-reviewer** - Parallel code review |
| Auth/payments code | **security-reviewer** - Security audits |
| API project | **api-documenter** - OpenAPI generation |
| Performance critical | **performance-analyzer** - Bottleneck detection |
| Frontend heavy | **ui-reviewer** - Accessibility review |
| Needs more tests | **test-writer** - Test generation |
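
A sketch of the first row: a read-only check for the 500-file threshold, plus the subagent file the user could create in response. Both function names, the excluded directories, and the prompt text are assumptions:

```bash
# Hypothetical check: succeed when the project has more than 500 files.
# Assumption: .git and node_modules should not count toward the total.
is_large_codebase() {
  n=$(find "${1:-.}" -type f ! -path '*/.git/*' ! -path '*/node_modules/*' | wc -l)
  [ "$n" -gt 500 ]
}

# Hypothetical scaffold, run by the user: a reviewer limited to read-only tools.
scaffold_code_reviewer() {
  dir="${1:-.}/.claude/agents"
  mkdir -p "$dir"
  cat > "$dir/code-reviewer.md" <<'EOF'
---
name: code-reviewer
description: Reviews changed code for bugs and maintainability issues
tools: Read, Glob, Grep
---

Review the files you are given and report issues ordered by severity.
EOF
}
```

Leaving `Edit` and `Write` out of `tools` keeps the reviewer from changing the code it inspects.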

#### E. Plugin Recommendations

See [references/plugins-reference.md](references/plugins-reference.md) for available plugins.

| Codebase Signal | Recommended Plugin |
|-----------------|-------------------|
| General productivity | **anthropic-agent-skills** - Core skills bundle |
| Document workflows | **docx**, **xlsx**, and **pdf** skills |
| Frontend development | **frontend-design** plugin |
| Building AI tools | **mcp-builder** for MCP development |

### Phase 3: Output Recommendations Report

Format recommendations clearly. **Only include 1-2 recommendations per category** - the most valuable ones for this specific codebase. Skip categories that aren't relevant.

```markdown
## Claude Code Automation Recommendations

I've analyzed your codebase and identified the top automations for each category. Here are my top 1-2 recommendations per type:

### Codebase Profile
- **Type**: [detected language/runtime]
- **Framework**: [detected framework]
- **Key Libraries**: [relevant libraries detected]

---

### 🔌 MCP Servers

#### context7
**Why**: [specific reason based on detected libraries]
**Install**: `claude mcp add context7`

---

### 🎯 Skills

#### [skill name]
**Why**: [specific reason]
**Create**: `.claude/skills/[name]/SKILL.md`
**Invocation**: User-only / Both / Claude-only
**Also available in**: [plugin-name] plugin (if applicable)
```yaml
---
name: [skill-name]
description: [what it does]
disable-model-invocation: true  # for user-only
---
```

---

### ⚡ Hooks

#### [hook name]
**Why**: [specific reason based on detected config]
**Where**: `.claude/settings.json`

---

### 🤖 Subagents

#### [agent name]
**Why**: [specific reason based on codebase patterns]
**Where**: `.claude/agents/[name].md`

---

**Want more?** Ask for additional recommendations for any specific category (e.g., "show me more MCP server options" or "what other hooks would help?").

**Want help implementing any of these?** Just ask and I can help you set up any of the recommendations above.
```

## Decision Framework

### When to Recommend MCP Servers
- External service integration needed (databases, APIs)
- Documentation lookup for libraries/SDKs
- Browser automation or testing
- Team tool integration (GitHub, Linear, Slack)
- Cloud infrastructure management

### When to Recommend Skills

- Document generation (docx, xlsx, pptx, pdf — also in plugins)
- Frequently repeated prompts or workflows
- Project-specific tasks with arguments
- Applying templates or scripts to tasks (skills can bundle supporting files)
- Quick actions invoked with `/skill-name`
- Workflows that should run in isolation (`context: fork`)

**Invocation control:**
- `disable-model-invocation: true` — User-only (for side effects: deploy, commit, send)
- `user-invocable: false` — Claude-only (for background knowledge)
- Default (omit both) — Both can invoke
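
These three cases can be sketched as a read-only check on an existing skill's frontmatter. The helper `invocation_mode` is hypothetical and assumes simple `key: value` lines between the first two `---` markers:

```bash
# Hypothetical helper: report who can invoke the skill defined in a SKILL.md file.
invocation_mode() {
  # Keep only the lines between the first and second "---" markers.
  fm=$(awk '/^---$/ { n++; next } n == 1' "$1")
  if printf '%s\n' "$fm" | grep -q '^disable-model-invocation:[[:space:]]*true'; then
    echo "User-only"
  elif printf '%s\n' "$fm" | grep -q '^user-invocable:[[:space:]]*false'; then
    echo "Claude-only"
  else
    echo "Both"
  fi
}
```

Running it over `.claude/skills/*/SKILL.md` can reveal side-effecting skills that are still open to model invocation.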

### When to Recommend Hooks
- Repetitive post-edit actions (formatting, linting)
- Protection rules (block sensitive file edits)
- Validation checks (tests, type checks)

### When to Recommend Subagents
- Specialized expertise needed (security, performance)
- Parallel review workflows
- Background quality checks

### When to Recommend Plugins
- Need multiple related skills
- Want pre-packaged automation bundles
- Team-wide standardization

---

## Configuration Tips

### MCP Server Setup

**Team sharing**: Check `.mcp.json` into repo so entire team gets same MCP servers

**Debugging**: Use `--mcp-debug` flag to identify configuration issues

**Prerequisites to recommend:**
- GitHub CLI (`gh`) - enables native GitHub operations
- Puppeteer/Playwright CLI - for browser MCP servers
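
A minimal sketch of a shareable `.mcp.json` and a prerequisite check the user could run. The function names are hypothetical, and launching context7 through `npx` with the `@upstash/context7-mcp` package is an assumption to confirm against that server's docs:

```bash
# Hypothetical helper: create a project-level .mcp.json without overwriting one.
write_mcp_config() {
  file="${1:-.}/.mcp.json"
  if [ -e "$file" ]; then
    echo "$file already exists; merge by hand" >&2
    return 1
  fi
  # Assumption: package name and npx launch command for context7.
  cat > "$file" <<'EOF'
{
  "mcpServers": {
    "context7": {
      "command": "npx",
      "args": ["-y", "@upstash/context7-mcp"]
    }
  }
}
EOF
}

# Hypothetical helper: print each named command that is not on PATH.
missing_prereqs() {
  for cmd in "$@"; do
    command -v "$cmd" >/dev/null 2>&1 || echo "$cmd"
  done
}
```

For example, `missing_prereqs gh npx` lists what still needs installing. Keep secrets out of the committed file.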

### Headless Mode (for CI/Automation)

Recommend headless Claude for automated pipelines:

```bash
# Pre-commit hook example
claude -p "fix lint errors in src/" --allowedTools Edit,Write

# CI pipeline with structured output
claude -p "<prompt>" --output-format stream-json | your_command
```
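
In a real pre-commit hook it may be better to call Claude only when linting fails. A sketch, assuming a hypothetical `lint_or_fix` wrapper and whatever lint command the project already uses:

```bash
# Hypothetical wrapper: pass the project's lint command as arguments.
lint_or_fix() {
  if "$@"; then
    return 0  # lint passed, no need to call Claude
  fi
  claude -p "fix lint errors in src/" --allowedTools Edit,Write
  echo "Lint failed; review and stage the fixes, then commit again." >&2
  return 1    # a non-zero hook exit status aborts the commit
}
```

Ending `.git/hooks/pre-commit` with a call such as `lint_or_fix npm run lint` aborts the commit after a fix, so automated edits are reviewed before they are committed.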

### Permissions for Hooks

Pre-approve tools in `.claude/settings.json` so Claude can use them without a permission prompt:

```json
{
  "permissions": {
    "allow": ["Edit", "Write", "Bash(npm test:*)", "Bash(git commit:*)"]
  }
}
```
