# Hooks Recommendations

Hooks automatically run commands in response to Claude Code events. They're ideal for enforcement and automation that should happen consistently.

**Note**: These are common patterns, not an exhaustive list. For tools or frameworks not covered here, use web search to find the best hooks to recommend.

## Auto-Formatting Hooks

### Prettier (JavaScript/TypeScript)
| Detection | File Exists |
|-----------|-------------|
| `.prettierrc`, `.prettierrc.json`, `prettier.config.js` | ✓ |

**Recommend**: PostToolUse hook on Edit/Write to auto-format
**Value**: Code stays formatted without manual effort

### ESLint (JavaScript/TypeScript)
| Detection | File Exists |
|-----------|-------------|
| `.eslintrc`, `.eslintrc.json`, `eslint.config.js` | ✓ |

**Recommend**: PostToolUse hook on Edit/Write to auto-fix
**Value**: Auto-fixable lint errors are corrected on every edit

### Black/isort (Python)
| Detection | File Exists |
|-----------|-------------|
| `pyproject.toml` with black/isort, `.black`, `setup.cfg` | ✓ |

**Recommend**: PostToolUse hook to format Python files
**Value**: Consistent Python formatting

### Ruff (Python - Modern)
| Detection | File Exists |
|-----------|-------------|
| `ruff.toml`, `pyproject.toml` with `[tool.ruff]` | ✓ |

**Recommend**: PostToolUse hook to lint and format Python files
**Value**: Fast Python linting and formatting from a single tool

### gofmt (Go)
| Detection | File Exists |
|-----------|-------------|
| `go.mod` | ✓ |

**Recommend**: PostToolUse hook to run `gofmt`
**Value**: Standard Go formatting

### rustfmt (Rust)
| Detection | File Exists |
|-----------|-------------|
| `Cargo.toml` | ✓ |

**Recommend**: PostToolUse hook to run `rustfmt`
**Value**: Standard Rust formatting
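
One script can cover all of these formatters by dispatching on the edited file's extension. This is a minimal sketch, assuming the hook receives JSON on stdin with the path at `tool_input.file_path`. The helper names and the `--hook` flag are hypothetical.

```python
import json
import subprocess
import sys
from pathlib import Path

# Commands run in order; the edited path is appended to each one.
JS = [["npx", "eslint", "--fix"], ["npx", "prettier", "--write"]]
FORMATTERS = {
    ".js": JS,
    ".jsx": JS,
    ".ts": JS,
    ".tsx": JS,
    # Swap in [["isort"], ["black"]] for Black/isort projects.
    ".py": [["ruff", "check", "--fix"], ["ruff", "format"]],
    ".go": [["gofmt", "-w"]],
    ".rs": [["rustfmt"]],
}


def commands_for(path):
    """Hypothetical helper: return the formatter commands for one file."""
    return [cmd + [path] for cmd in FORMATTERS.get(Path(path).suffix, [])]


def main():
    # Assumption: the payload carries tool_input.file_path.
    payload = json.load(sys.stdin)
    path = payload.get("tool_input", {}).get("file_path", "")
    for cmd in commands_for(path):
        try:
            subprocess.run(cmd, check=False)
        except FileNotFoundError:
            print(f"skipped: {cmd[0]} is not installed", file=sys.stderr)
    return 0


# Hypothetical flag: stdin is read only when the script runs as a hook.
if __name__ == "__main__" and "--hook" in sys.argv:
    sys.exit(main())
```

ESLint runs before Prettier so that Prettier has the final say on layout. Invoked directly, `rustfmt` does not read the edition from `Cargo.toml`, so a Rust project may need to add `--edition` to that entry.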

---

## Type Checking Hooks

### TypeScript
| Detection | File Exists |
|-----------|-------------|
| `tsconfig.json` | ✓ |

**Recommend**: PostToolUse hook to run `tsc --noEmit`
**Value**: Catch type errors immediately
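
A type-check hook only helps if the errors reach Claude. The sketch here assumes the path arrives at `tool_input.file_path` on stdin, that `CLAUDE_PROJECT_DIR` points at the project root, and that exit code 2 passes stderr back to Claude. The `check` helper and the `--hook` flag are hypothetical.

```python
import json
import os
import subprocess
import sys
from pathlib import Path

TS_SUFFIXES = {".ts", ".tsx", ".mts", ".cts"}
TSC = ["npx", "tsc", "--noEmit"]


def check(path, command=TSC):
    """Hypothetical helper: type-check the project after a TypeScript edit."""
    if Path(path).suffix not in TS_SUFFIXES:
        return 0
    # Assumption: CLAUDE_PROJECT_DIR is the directory holding tsconfig.json.
    root = os.environ.get("CLAUDE_PROJECT_DIR", ".")
    result = subprocess.run(command, cwd=root, capture_output=True, text=True)
    if result.returncode != 0:
        # tsc prints diagnostics to stdout, so forward them to stderr.
        print(result.stdout + result.stderr, file=sys.stderr)
        return 2  # Assumption: exit code 2 shows stderr to Claude.
    return 0


# Hypothetical flag: stdin is read only when the script runs as a hook.
if __name__ == "__main__" and "--hook" in sys.argv:
    payload = json.load(sys.stdin)
    sys.exit(check(payload.get("tool_input", {}).get("file_path", "")))
```

The edited path only decides whether to run. It is not passed to `tsc`, because `tsc` does not use `tsconfig.json` when source files are named on the command line.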

### mypy/pyright (Python)
| Detection | File Exists |
|-----------|-------------|
| `mypy.ini`, `pyrightconfig.json`, pyproject.toml with mypy | ✓ |

**Recommend**: PostToolUse hook for type checking
**Value**: Catch type errors in Python
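
The detected config file can also pick the checker. As a rough sketch, this script prefers pyright when `pyrightconfig.json` exists and falls back to mypy otherwise. That preference, the `tool_input.file_path` field, the meaning of exit code 2, the helper names, and the `--hook` flag are all assumptions.

```python
import json
import subprocess
import sys
from pathlib import Path


def checker_command(root, path):
    """Hypothetical helper: return the check command, or None for non-Python files."""
    if Path(path).suffix not in {".py", ".pyi"}:
        return None
    # Assumption: a pyright config file means the project prefers pyright.
    tool = "pyright" if (Path(root) / "pyrightconfig.json").is_file() else "mypy"
    return [tool, path]


def main():
    # Assumption: the payload carries tool_input.file_path.
    path = json.load(sys.stdin).get("tool_input", {}).get("file_path", "")
    command = checker_command(Path.cwd(), path)
    if command is None:
        return 0
    result = subprocess.run(command, capture_output=True, text=True)
    if result.returncode != 0:
        print(result.stdout + result.stderr, file=sys.stderr)
        return 2  # Assumption: exit code 2 shows stderr to Claude.
    return 0


# Hypothetical flag: stdin is read only when the script runs as a hook.
if __name__ == "__main__" and "--hook" in sys.argv:
    sys.exit(main())
```

Checking only the edited file keeps the hook fast, but it can miss errors in other files that import the changed code.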

---

## Protection Hooks

### Block Sensitive File Edits
| Detection | Presence Of |
|-----------|-------------|
| `.env`, `.env.local`, `.env.production` | Environment files |
| `credentials.json`, `secrets.yaml` | Secret files |
| `.git/` directory | Git internals |

**Recommend**: PreToolUse hook that blocks Edit/Write to these paths
**Value**: Prevent accidental secret exposure or git corruption
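
A minimal sketch of such a guard, covering the paths in the table. It assumes the target path arrives at `tool_input.file_path` on stdin and that exit code 2 from a PreToolUse hook blocks the tool call and passes stderr to Claude. The helper names and the `--hook` flag are hypothetical.

```python
import json
import sys
from pathlib import PurePath

PROTECTED_NAMES = {
    ".env",
    ".env.local",
    ".env.production",
    "credentials.json",
    "secrets.yaml",
}


def is_protected(path):
    """Hypothetical helper: match listed file names and anything under .git/."""
    target = PurePath(path)
    # Comparing whole path components leaves .gitignore and .github/ editable.
    return target.name in PROTECTED_NAMES or ".git" in target.parts


def main():
    # Assumption: the payload carries tool_input.file_path.
    path = json.load(sys.stdin).get("tool_input", {}).get("file_path", "")
    if is_protected(path):
        print(f"Blocked: {path} is a protected file.", file=sys.stderr)
        return 2  # Assumption: exit code 2 blocks the tool call.
    return 0


# Hypothetical flag: stdin is read only when the script runs as a hook.
if __name__ == "__main__" and "--hook" in sys.argv:
    sys.exit(main())
```

A hook matched to Edit/Write does not see shell commands, so treat it as a guardrail against mistakes rather than a security boundary.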

### Block Lock File Edits
| Detection | Presence Of |
|-----------|-------------|
| `package-lock.json`, `yarn.lock`, `pnpm-lock.yaml` | JS lock files |
| `Cargo.lock`, `poetry.lock`, `Pipfile.lock` | Other lock files |

**Recommend**: PreToolUse hook that blocks direct edits
**Value**: Lock files change only through the package manager
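
Naming the right package manager in the block message gives Claude a way forward. This sketch assumes the path arrives at `tool_input.file_path` on stdin and that exit code 2 blocks the edit; the helper names and the `--hook` flag are hypothetical.

```python
import json
import sys
from pathlib import PurePath

# Each lock file mapped to the tool that generates it.
LOCK_FILES = {
    "package-lock.json": "npm",
    "yarn.lock": "yarn",
    "pnpm-lock.yaml": "pnpm",
    "Cargo.lock": "cargo",
    "poetry.lock": "poetry",
    "Pipfile.lock": "pipenv",
}


def block_reason(path):
    """Hypothetical helper: return a message for lock files, else None."""
    name = PurePath(path).name
    manager = LOCK_FILES.get(name)
    if manager is None:
        return None
    return f"Do not edit {name} directly; update it with {manager}."


def main():
    # Assumption: the payload carries tool_input.file_path.
    path = json.load(sys.stdin).get("tool_input", {}).get("file_path", "")
    reason = block_reason(path)
    if reason:
        print(reason, file=sys.stderr)
        return 2  # Assumption: exit code 2 blocks the tool call.
    return 0


# Hypothetical flag: stdin is read only when the script runs as a hook.
if __name__ == "__main__" and "--hook" in sys.argv:
    sys.exit(main())
```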

---

## Test Runner Hooks

### Jest (JavaScript/TypeScript)
| Detection | Presence Of |
|-----------|-------------|
| `jest.config.js`, `jest` in `package.json` | Jest configured |
| `__tests__/`, `*.test.ts`, `*.spec.ts` | Test files exist |

**Recommend**: PostToolUse hook to run related tests after each edit
**Value**: Immediate test feedback on changes
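
Jest's `--findRelatedTests` option selects the tests that depend on a given file, which avoids running the full suite on every edit. A minimal sketch, assuming the path arrives at `tool_input.file_path` on stdin and exit code 2 passes stderr to Claude; the helper names and the `--hook` flag are hypothetical.

```python
import json
import subprocess
import sys
from pathlib import Path

JS_SUFFIXES = {".js", ".jsx", ".ts", ".tsx"}


def jest_command(path):
    """Hypothetical helper: build the Jest call, or None for unrelated files."""
    if Path(path).suffix not in JS_SUFFIXES:
        return None
    # --passWithNoTests keeps files without tests from counting as failures.
    return ["npx", "jest", "--passWithNoTests", "--findRelatedTests", path]


def main():
    # Assumption: the payload carries tool_input.file_path.
    path = json.load(sys.stdin).get("tool_input", {}).get("file_path", "")
    command = jest_command(path)
    if command is None:
        return 0
    result = subprocess.run(command, capture_output=True, text=True)
    if result.returncode != 0:
        print(result.stdout + result.stderr, file=sys.stderr)
        return 2  # Assumption: exit code 2 shows stderr to Claude.
    return 0


# Hypothetical flag: stdin is read only when the script runs as a hook.
if __name__ == "__main__" and "--hook" in sys.argv:
    sys.exit(main())
```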

### pytest (Python)
| Detection | Presence Of |
|-----------|-------------|
| `pytest.ini`, `pyproject.toml` with pytest | pytest configured |
| `tests/`, `test_*.py` | Test files exist |

**Recommend**: PostToolUse hook to run pytest on changed files
**Value**: Immediate test feedback
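
The hook needs a rule for mapping a source file to its tests. This sketch uses a simple naming convention, assuming `foo.py` is tested by `tests/test_foo.py`. The `tool_input.file_path` field and the meaning of exit code 2 are also assumptions, and the helper names and `--hook` flag are hypothetical.

```python
import json
import subprocess
import sys
from pathlib import Path


def find_test(path, root):
    """Hypothetical helper: return the test file for an edit, or None."""
    edited = Path(path)
    if edited.suffix != ".py":
        return None
    if edited.name.startswith("test_"):
        return edited  # The edited file is itself a test module.
    # Assumption: foo.py is covered by tests/test_foo.py.
    candidate = Path(root) / "tests" / f"test_{edited.name}"
    return candidate if candidate.is_file() else None


def main():
    # Assumption: the payload carries tool_input.file_path.
    path = json.load(sys.stdin).get("tool_input", {}).get("file_path", "")
    target = find_test(path, Path.cwd())
    if target is None:
        return 0
    command = [sys.executable, "-m", "pytest", "-q", str(target)]
    result = subprocess.run(command, capture_output=True, text=True)
    # pytest exits with 5 when it collects no tests; treat that as success.
    if result.returncode not in (0, 5):
        print(result.stdout + result.stderr, file=sys.stderr)
        return 2  # Assumption: exit code 2 shows stderr to Claude.
    return 0


# Hypothetical flag: stdin is read only when the script runs as a hook.
if __name__ == "__main__" and "--hook" in sys.argv:
    sys.exit(main())
```

Check the project's actual test layout before recommending this mapping, since nested test directories need a different rule.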

---

## Notification Hooks

Notification hooks run when Claude Code sends notifications. Use matchers to filter by notification type.

### Permission Alerts
| Matcher | Use Case |
|---------|----------|
| `permission_prompt` | Alert when Claude requests permissions |

**Recommend**: Play a sound, send a desktop notification, or log permission requests
**Value**: Never miss permission prompts when multitasking
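
For the logging option, one possible approach is to append each request as a JSON line. This sketch assumes the notification payload on stdin has a `message` field; the log path, the helper name, and the `--hook` flag are hypothetical.

```python
import json
import sys
from datetime import datetime, timezone
from pathlib import Path

# Hypothetical log location; choose any writable path.
LOG_FILE = Path.home() / ".claude" / "permission-requests.log"


def format_entry(payload, now):
    """Hypothetical helper: serialize one notification as a JSON line."""
    # Assumption: the payload carries a human-readable "message" field.
    return json.dumps({"time": now.isoformat(), "message": payload.get("message", "")})


# Hypothetical flag: stdin is read only when the script runs as a hook.
if __name__ == "__main__" and "--hook" in sys.argv:
    entry = format_entry(json.load(sys.stdin), datetime.now(timezone.utc))
    LOG_FILE.parent.mkdir(parents=True, exist_ok=True)
    with LOG_FILE.open("a", encoding="utf-8") as log:
        log.write(entry + "\n")
```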

### Idle Notifications
| Matcher | Use Case |
|---------|----------|
| `idle_prompt` | Alert when Claude is waiting for input (60+ seconds idle) |

**Recommend**: Play a sound or send a notification when Claude needs attention
**Value**: Know when Claude is ready for your input

### Example Configuration

This example uses the macOS commands `afplay` and `osascript`.

```json
{
  "hooks": {
    "Notification": [
      {
        "matcher": "permission_prompt",
        "hooks": [
          {
            "type": "command",
            "command": "afplay /System/Library/Sounds/Ping.aiff"
          }
        ]
      },
      {
        "matcher": "idle_prompt",
        "hooks": [
          {
            "type": "command",
            "command": "osascript -e 'display notification \"Claude is waiting\" with title \"Claude Code\"'"
          }
        ]
      }
    ]
  }
}
```
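
For teams on mixed platforms, the `command` field can point to a small script instead of calling `osascript` directly. A minimal sketch, assuming Linux desktops provide `notify-send`; the helper name is hypothetical, and other platforms are skipped silently.

```python
import platform
import shutil
import subprocess

TITLE = "Claude Code"
MESSAGE = "Claude is waiting"


def notify_command(system):
    """Hypothetical helper: return a notification command, or None if unsupported."""
    if system == "Darwin":
        script = f'display notification "{MESSAGE}" with title "{TITLE}"'
        return ["osascript", "-e", script]
    if system == "Linux":
        # Assumption: notify-send (libnotify) is available on the desktop.
        return ["notify-send", TITLE, MESSAGE]
    return None


if __name__ == "__main__":
    command = notify_command(platform.system())
    # Do nothing when the platform is unsupported or the tool is missing.
    if command and shutil.which(command[0]):
        subprocess.run(command, check=False)
```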

### Available Matchers

| Matcher | Triggers When |
|---------|---------------|
| `permission_prompt` | Claude needs permission for a tool |
| `idle_prompt` | Claude has been waiting for input (60+ seconds) |
| `auth_success` | Authentication succeeds |
| `elicitation_dialog` | An MCP tool needs input |

---

## Quick Reference: Detection → Recommendation

| If You See | Recommend This Hook |
|------------|-------------------|
| Prettier config | Auto-format on Edit/Write |
| ESLint config | Auto-lint on Edit/Write |
| Ruff/Black config | Auto-format Python |
| `tsconfig.json` | Type-check on Edit |
| Test directory | Run related tests on Edit |
| `.env` files | Block `.env` edits |
| Lock files | Block lock file edits |
| Go project | `gofmt` on Edit |
| Rust project | `rustfmt` on Edit |
| Multitasking workflow | Notification hooks for alerts |
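
The file-based rows of this table can be sketched as a scan of the project root. The `recommend` helper is hypothetical, and it assumes markers live at the top level (a monorepo would need a deeper search). The multitasking row is left out because no file signals it.

```python
from pathlib import Path

# Marker files from the detection tables, paired with the hook to recommend.
RULES = [
    ((".prettierrc", ".prettierrc.json", "prettier.config.js"), "Auto-format on Edit/Write"),
    ((".eslintrc", ".eslintrc.json", "eslint.config.js"), "Auto-lint on Edit/Write"),
    (("tsconfig.json",), "Type-check on Edit"),
    (("__tests__", "tests"), "Run related tests on Edit"),
    ((".env", ".env.local", ".env.production"), "Block .env edits"),
    (
        ("package-lock.json", "yarn.lock", "pnpm-lock.yaml",
         "Cargo.lock", "poetry.lock", "Pipfile.lock"),
        "Block lock file edits",
    ),
    (("go.mod",), "gofmt on Edit"),
    (("Cargo.toml",), "rustfmt on Edit"),
]


def recommend(root):
    """Hypothetical helper: list hook recommendations for a project root."""
    root = Path(root)
    # Assumption: markers sit directly in the project root.
    found = [hook for names, hook in RULES if any((root / n).exists() for n in names)]
    # Ruff and Black settings may live inside pyproject.toml, so read its text.
    pyproject = root / "pyproject.toml"
    text = pyproject.read_text(encoding="utf-8") if pyproject.is_file() else ""
    if (root / "ruff.toml").is_file() or "[tool.ruff" in text or "[tool.black" in text:
        found.append("Auto-format Python")
    return found


if __name__ == "__main__":
    for hook in recommend("."):
        print(hook)
```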

---

## Hook Placement

Hooks go in `.claude/settings.json`:

```
.claude/
└── settings.json  ← Hook configurations here
```

Recommend creating the `.claude/` directory if it doesn't exist.
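
Adding a hook should preserve whatever the file already contains. This sketch creates the directory if needed and merges one entry using the same JSON shape as the notification example. The `add_hook` helper is hypothetical, and it assumes an existing `settings.json` is plain, valid JSON.

```python
import json
from pathlib import Path


def add_hook(root, event, matcher, command):
    """Hypothetical helper: register a command hook in .claude/settings.json."""
    path = Path(root) / ".claude" / "settings.json"
    path.parent.mkdir(parents=True, exist_ok=True)
    # Assumption: an existing file is valid JSON without comments.
    settings = json.loads(path.read_text(encoding="utf-8")) if path.is_file() else {}
    entries = settings.setdefault("hooks", {}).setdefault(event, [])
    entry = {"matcher": matcher, "hooks": [{"type": "command", "command": command}]}
    # Skip identical entries so repeated calls do not register the hook twice.
    if entry not in entries:
        entries.append(entry)
    path.write_text(json.dumps(settings, indent=2) + "\n", encoding="utf-8")
    return settings
```

For example, `add_hook(".", "PostToolUse", "Edit|Write", "python3 .claude/hooks/format.py")` would register a formatter, assuming `Edit|Write` matches both tools and the hypothetical script path exists.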
