# MCP Server Recommendations

MCP (Model Context Protocol) servers extend Claude's capabilities by connecting to external tools and services.

**Note**: This list covers common MCP servers and is not exhaustive. Use web search to find servers for the specific services and integrations the codebase uses.

## Setup & Team Sharing

**Connection methods:**
1. **Project config** (`.mcp.json`) - Available only in that project directory
2. **Global config** (`~/.claude.json`) - Available across all of your projects
3. **Checked-in `.mcp.json`** - The same project file committed to git, so it is available to the entire team (recommended)

**Tip**: Check `.mcp.json` into git so your whole team gets the same MCP servers.
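
As a minimal sketch of what a shared `.mcp.json` holds, the script below merges server entries into the file without dropping existing ones. The `mcpServers` / `command` / `args` layout is an assumption worth checking against the current Claude Code docs, and `add_server` and `example-mcp` are hypothetical names.

```python
import json
import tempfile
from pathlib import Path


def add_server(project_dir, name, command, args):
    """Hypothetical helper: add or replace one entry in .mcp.json."""
    path = Path(project_dir) / ".mcp.json"
    # Load the existing file so entries from teammates are preserved.
    config = json.loads(path.read_text()) if path.exists() else {}
    # Assumed layout: {"mcpServers": {name: {"command": ..., "args": [...]}}}
    servers = config.setdefault("mcpServers", {})
    servers[name] = {"command": command, "args": list(args)}
    path.write_text(json.dumps(config, indent=2) + "\n")
    return config


# Run against a throwaway directory so no real project file is touched.
with tempfile.TemporaryDirectory() as project:
    add_server(project, "convex", "npx", ["convex", "mcp", "start"])
    config = add_server(project, "example", "example-mcp", [])  # hypothetical server

print(sorted(config["mcpServers"]))  # ['convex', 'example']
```

Because the file is committed, keep tokens and passwords out of it.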

**Debugging**: Use `claude --mcp-debug` to identify configuration issues.

## Documentation & Knowledge

### context7
**Best for**: Projects using popular libraries/SDKs where you want Claude to code with up-to-date documentation

| Recommend When | Examples |
|----------------|----------|
| Using frontend frameworks | React, Vue, Angular |
| Using backend frameworks | Express, FastAPI, Django |
| Using ORMs | Prisma, Drizzle |
| Using third-party APIs | Stripe, Twilio, SendGrid |
| Using cloud SDKs | AWS SDK, Google Cloud |
| Using AI/ML libraries | LangChain, OpenAI SDK |

**Value**: Claude fetches live documentation instead of relying on training data, reducing hallucinated APIs and outdated patterns.
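
One way to check these signals in a JavaScript project is to look up `package.json` dependencies in a small table. This is a sketch: the mapping from library to npm package name is an assumed, partial list, and `context7_matches` is a hypothetical helper. Python frameworks such as FastAPI and Django would need a similar pass over that ecosystem's dependency files.

```python
import json

# Assumed, partial mapping of npm package name to library category.
CONTEXT7_HINTS = {
    "react": "frontend",
    "vue": "frontend",
    "@angular/core": "frontend",
    "express": "backend",
    "prisma": "orm",
    "drizzle-orm": "orm",
    "stripe": "third-party api",
    "twilio": "third-party api",
    "langchain": "ai/ml",
    "openai": "ai/ml",
}


def context7_matches(package_json_text):
    """Hypothetical helper: return known libraries found in package.json."""
    pkg = json.loads(package_json_text)
    # Tools such as Prisma often live in devDependencies, so merge both.
    deps = {**pkg.get("dependencies", {}), **pkg.get("devDependencies", {})}
    return {name: CONTEXT7_HINTS[name] for name in sorted(deps) if name in CONTEXT7_HINTS}


sample = json.dumps({
    "dependencies": {"react": "*", "left-pad": "*"},
    "devDependencies": {"prisma": "*"},
})
print(context7_matches(sample))  # {'prisma': 'orm', 'react': 'frontend'}
```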

---

## Browser & Frontend

### Playwright MCP
**Best for**: Frontend projects needing browser automation, testing, or screenshots

| Recommend When | Examples |
|----------------|----------|
| React/Vue/Angular app | UI component testing |
| E2E tests needed | User flow validation |
| Visual regression testing | Screenshot comparisons |
| Debugging UI issues | See what the user sees |
| Form testing | Multi-step workflows |

**Value**: Claude can interact with your running app, take screenshots, fill forms, and verify UI behavior.

### Puppeteer MCP
**Best for**: Headless browser automation, web scraping

| Recommend When | Examples |
|----------------|----------|
| PDF generation from HTML | Report generation |
| Web scraping tasks | Data extraction |
| Headless testing | CI environments |

---

## Databases

### Supabase MCP
**Best for**: Projects using Supabase for backend/database

| Recommend When | Examples |
|----------------|----------|
| Supabase project detected | `@supabase/supabase-js` in deps |
| Auth + database needs | User management apps |
| Real-time features | Live data sync |

**Value**: Claude can query tables, manage auth, and interact with Supabase storage directly.

### Convex MCP
**Best for**: Projects using Convex as the backend (reactive database + server functions + auth + storage + scheduling, all on one platform)

| Recommend When | Examples |
|----------------|----------|
| Convex project detected | `convex` in deps, `convex/` directory present, `convex.json` at repo root |
| Real-time / reactive UI | `useQuery` / `useMutation` / `useAction` from `convex/react` |
| Mobile + Convex | `convex/react-native` in deps |
| AI / chat / agent features on Convex | `@convex-dev/agent` in deps |

**Value**: Claude can introspect the live deployment (tables, function specs, env vars, logs) and execute queries/mutations against it via tools like `tables`, `function-spec`, `data`, `run-once-query`, `logs`, `env list/set/get`. Run via `npx convex mcp start`.
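
Hook names such as `useQuery` also appear in other libraries, so the reactive-UI signal only counts when the import comes from `convex/react`. A rough sketch of that check, assuming plain named imports (`convex_hooks` is a hypothetical helper, and a regex is used in place of a real parser):

```python
import re

# Matches named imports whose module is exactly convex/react.
HOOK_IMPORT = re.compile(r"""import\s*\{([^}]*)\}\s*from\s*['"]convex/react['"]""")
REACTIVE_HOOKS = {"useQuery", "useMutation", "useAction"}


def convex_hooks(source):
    """Hypothetical helper: list Convex hooks imported by one source file."""
    found = set()
    for match in HOOK_IMPORT.finditer(source):
        for item in match.group(1).split(","):
            words = item.split()
            # The first word is the exported name, even in `useQuery as q`.
            if words and words[0] in REACTIVE_HOOKS:
                found.add(words[0])
    return sorted(found)


sample = """
import { useQuery } from "@tanstack/react-query";
import { useMutation, useAction as act } from "convex/react";
"""
print(convex_hooks(sample))  # ['useAction', 'useMutation']
```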

### PostgreSQL MCP
**Best for**: Direct PostgreSQL database access

| Recommend When | Examples |
|----------------|----------|
| Raw PostgreSQL usage | No ORM layer |
| Database migrations | Schema management |
| Data analysis tasks | Complex queries |
| Debugging data issues | Inspect actual data |

### Neon MCP
**Best for**: Neon serverless Postgres users

### Turso MCP
**Best for**: Turso/libSQL edge database users
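
A project can match several database servers at once, for example Neon and generic PostgreSQL. One possible tie-breaker, sketched below, prefers the platform-specific server. The Neon and Turso package names, the priority order, and `pick_database_server` are assumptions for illustration.

```python
# Assumed priority: platform-specific packages first, generic drivers last.
DATABASE_PRIORITY = [
    ("@supabase/supabase-js", "Supabase MCP"),
    ("convex", "Convex MCP"),
    ("@neondatabase/serverless", "Neon MCP"),  # assumed Neon signal
    ("@libsql/client", "Turso MCP"),  # assumed Turso/libSQL signal
    ("pg", "PostgreSQL MCP"),
    ("postgres", "PostgreSQL MCP"),
]


def pick_database_server(deps):
    """Hypothetical helper: return the highest-priority match, or None."""
    names = set(deps)
    for package, server in DATABASE_PRIORITY:
        if package in names:
            return server
    return None


print(pick_database_server(["pg", "@neondatabase/serverless"]))  # Neon MCP
```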

---

## Version Control & DevOps

### GitHub MCP
**Best for**: GitHub-hosted repositories needing issue/PR integration

| Recommend When | Examples |
|----------------|----------|
| GitHub repository | `.git` with GitHub remote |
| Issue-driven development | Reference issues in commits |
| PR workflows | Review, merge operations |
| GitHub Actions | CI/CD pipeline access |
| Release management | Tag and release automation |

**Value**: Claude can create issues, review PRs, check workflow runs, and manage releases.

### GitLab MCP
**Best for**: GitLab-hosted repositories
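
Choosing between GitHub and GitLab comes down to the remote's host, and remotes appear in both URL form and scp-style SSH form. A minimal sketch, assuming the input is the output of `git remote get-url origin` (the helper names and `acme/app` are hypothetical):

```python
from urllib.parse import urlparse

# Assumption: only the public hosts are mapped.
HOST_TO_SERVER = {"github.com": "GitHub MCP", "gitlab.com": "GitLab MCP"}


def remote_host(url):
    """Hypothetical helper: extract the host from a git remote URL."""
    url = url.strip()
    if "://" in url:
        # https://host/path or ssh://user@host/path
        return urlparse(url).hostname or ""
    # scp-style syntax: user@host:path
    return url.split("@", 1)[-1].split(":", 1)[0].lower()


def vcs_server(url):
    """Hypothetical helper: map a remote to a server name, or None."""
    return HOST_TO_SERVER.get(remote_host(url))


print(vcs_server("git@github.com:acme/app.git"))  # GitHub MCP
print(vcs_server("https://gitlab.com/acme/app.git"))  # GitLab MCP
```

Self-hosted instances use their own domains, so they return `None` here until added to the mapping.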

### Linear MCP
**Best for**: Teams using Linear for issue tracking

| Recommend When | Examples |
|----------------|----------|
| Linear workspace | Issue references like `ABC-123` |
| Sprint planning | Backlog management |
| Issue creation from code | Auto-create issues for TODOs |
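
References like `ABC-123` can be pulled from commit messages with a regex. This sketch assumes an uppercase prefix of two or more letters; the ignore list and `issue_refs` are illustrative additions.

```python
import re

ISSUE_REF = re.compile(r"\b([A-Z]{2,})-(\d+)\b")
# Assumed ignore list for common lookalikes such as UTF-8 and SHA-256.
IGNORED_PREFIXES = {"UTF", "SHA", "ISO", "RFC"}


def issue_refs(messages):
    """Hypothetical helper: collect unique issue references."""
    refs = set()
    for message in messages:
        for prefix, number in ISSUE_REF.findall(message):
            if prefix not in IGNORED_PREFIXES:
                refs.add(f"{prefix}-{number}")
    return sorted(refs)


commits = [
    "ABC-123 fix login redirect",
    "Switch output to UTF-8",
    "Refs ABC-124, ABC-123",
]
print(issue_refs(commits))  # ['ABC-123', 'ABC-124']
```

Jira keys have the same shape, so a match is a hint to confirm with the team rather than proof that Linear is in use.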

---

## Cloud Infrastructure

### AWS MCP
**Best for**: AWS infrastructure management

| Recommend When | Examples |
|----------------|----------|
| AWS SDK in dependencies | `@aws-sdk/*` packages |
| Infrastructure as code | Terraform, CDK, SAM |
| Lambda development | Serverless functions |
| S3, DynamoDB usage | Cloud data services |
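
The `@aws-sdk/*` entry is a glob over package names, and infrastructure as code usually shows up as marker files. The sketch below collects both kinds of evidence; the marker file patterns and `aws_evidence` are assumptions.

```python
from fnmatch import fnmatchcase
from pathlib import PurePosixPath

# Assumed marker files for each infrastructure-as-code tool.
IAC_MARKERS = {"*.tf": "Terraform", "cdk.json": "CDK", "samconfig.toml": "SAM"}


def aws_evidence(deps, paths):
    """Hypothetical helper: return matching packages and detected IaC tools."""
    packages = sorted(d for d in deps if fnmatchcase(d, "@aws-sdk/*"))
    # Compare file names only, so markers in subdirectories still count.
    names = [PurePosixPath(p).name for p in paths]
    tools = sorted(
        tool
        for pattern, tool in IAC_MARKERS.items()
        if any(fnmatchcase(name, pattern) for name in names)
    )
    return packages, tools


evidence = aws_evidence(["@aws-sdk/client-s3", "react"], ["infra/main.tf", "cdk.json"])
print(evidence)  # (['@aws-sdk/client-s3'], ['CDK', 'Terraform'])
```

Terraform files alone do not imply AWS, so check the provider before recommending this server on that signal.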

### Cloudflare MCP
**Best for**: Cloudflare Workers, Pages, R2, D1

| Recommend When | Examples |
|----------------|----------|
| Cloudflare Workers | Edge functions |
| Pages deployment | Static site hosting |
| R2 storage | Object storage |
| D1 database | Edge SQL database |

### Vercel MCP
**Best for**: Vercel deployment and configuration

---

## Monitoring & Observability

### Sentry MCP
**Best for**: Error tracking and debugging

| Recommend When | Examples |
|----------------|----------|
| Sentry configured | `@sentry/*` in deps |
| Production debugging | Investigate errors |
| Error patterns | Group similar issues |
| Release tracking | Correlate deploys with errors |

**Value**: Claude can investigate Sentry issues, find root causes, and suggest fixes.

### Datadog MCP
**Best for**: APM, logs, and metrics

---

## Communication

### Slack MCP
**Best for**: Slack workspace integration

| Recommend When | Examples |
|----------------|----------|
| Team uses Slack | Send notifications |
| Deployment notifications | Alert channels |
| Incident response | Post updates |

### Notion MCP
**Best for**: Notion workspace for documentation

| Recommend When | Examples |
|----------------|----------|
| Notion for docs | Read/update pages |
| Knowledge base | Search documentation |
| Meeting notes | Create summaries |

---

## File & Data

### Filesystem MCP
**Best for**: Enhanced file operations beyond built-in tools

| Recommend When | Examples |
|----------------|----------|
| Complex file operations | Batch processing |
| File watching | Monitor changes |
| Advanced search | Custom patterns |

### Memory MCP
**Best for**: Persistent memory across sessions

| Recommend When | Examples |
|----------------|----------|
| Long-running projects | Remember context between sessions |
| User preferences | Store settings |
| Recurring patterns | Build up project knowledge over time |

**Value**: Claude remembers project context, decisions, and patterns across conversations.

---

## Containers & DevOps

### Docker MCP
**Best for**: Container management

| Recommend When | Examples |
|----------------|----------|
| Docker Compose file | Container orchestration |
| Dockerfile present | Build images |
| Container debugging | Inspect logs, exec into containers |

### Kubernetes MCP
**Best for**: Kubernetes cluster management

| Recommend When | Examples |
|----------------|----------|
| K8s manifests | Deploy, scale pods |
| Helm charts | Package management |
| Cluster debugging | Pod logs, status |
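
Docker and Helm files can be spotted by name, while Kubernetes manifests are ordinary YAML files and need a content check. A rough sketch, assuming any YAML file with top-level `apiVersion` and `kind` keys is a manifest (`container_servers` and the sample paths are hypothetical):

```python
import re
from pathlib import PurePosixPath

COMPOSE_NAMES = {"docker-compose.yml", "docker-compose.yaml", "compose.yml", "compose.yaml"}


def container_servers(files):
    """Hypothetical helper: `files` maps repo-relative paths to file text."""
    servers = set()
    for path, text in files.items():
        name = PurePosixPath(path).name
        if name == "Dockerfile" or name in COMPOSE_NAMES:
            servers.add("Docker MCP")
        elif name == "Chart.yaml":
            servers.add("Kubernetes MCP")  # Helm chart metadata file
        elif name.endswith((".yml", ".yaml")) and all(
            # Assumption: unindented apiVersion and kind keys mark a manifest.
            re.search(rf"^{key}:[ \t]*\S", text, re.MULTILINE)
            for key in ("apiVersion", "kind")
        ):
            servers.add("Kubernetes MCP")
    return sorted(servers)


sample = {
    "Dockerfile": "FROM scratch\n",
    "k8s/web.yaml": "apiVersion: apps/v1\nkind: Deployment\n",
}
print(container_servers(sample))  # ['Docker MCP', 'Kubernetes MCP']
```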

---

## AI & ML

### Exa MCP
**Best for**: Web search and research

| Recommend When | Examples |
|----------------|----------|
| Research tasks | Find current info |
| Competitive analysis | Market research |
| Documentation gaps | Find examples |

---

## Quick Reference: Detection Patterns

| Look For | Suggests MCP Server |
|----------|-------------------|
| Popular npm packages | context7 |
| React/Vue/Next.js | Playwright MCP |
| `@supabase/supabase-js` | Supabase MCP |
| `convex` in deps, `convex/` directory, or `convex.json` | Convex MCP |
| `pg` or `postgres` | PostgreSQL MCP |
| GitHub remote | GitHub MCP |
| `.linear` or Linear refs | Linear MCP |
| `@aws-sdk/*` | AWS MCP |
| `@sentry/*` | Sentry MCP |
| `docker-compose.yml` | Docker MCP |
| Slack webhook URLs | Slack MCP |
| `@anthropic-ai/sdk` | context7 for Anthropic docs |
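
Most rows in this table can be expressed as glob rules over a few kinds of evidence. The sketch below is one way to do that; the `deps` / `files` / `remotes` / `text` input shape, the Slack webhook pattern, and `recommend` are assumptions. The "popular npm packages" and Linear rows are left out because they need more than a single glob.

```python
from fnmatch import fnmatchcase

# (evidence kind, glob pattern, suggested server), in table order.
RULES = [
    ("deps", "react", "Playwright MCP"),
    ("deps", "vue", "Playwright MCP"),
    ("deps", "next", "Playwright MCP"),
    ("deps", "@supabase/supabase-js", "Supabase MCP"),
    ("deps", "convex", "Convex MCP"),
    ("files", "convex/*", "Convex MCP"),
    ("files", "convex.json", "Convex MCP"),
    ("deps", "pg", "PostgreSQL MCP"),
    ("deps", "postgres", "PostgreSQL MCP"),
    ("remotes", "*github.com[:/]*", "GitHub MCP"),
    ("deps", "@aws-sdk/*", "AWS MCP"),
    ("deps", "@sentry/*", "Sentry MCP"),
    ("files", "docker-compose.yml", "Docker MCP"),
    ("text", "*hooks.slack.com/services/*", "Slack MCP"),  # assumed URL pattern
    ("deps", "@anthropic-ai/sdk", "context7"),
]


def recommend(repo):
    """Hypothetical helper: return each suggested server once, in rule order."""
    found = []
    for kind, pattern, server in RULES:
        values = repo.get(kind, [])
        if server not in found and any(fnmatchcase(v, pattern) for v in values):
            found.append(server)
    return found


repo = {
    "deps": ["next", "pg", "@sentry/node"],
    "files": ["docker-compose.yml"],
    "remotes": ["git@github.com:acme/app.git"],  # hypothetical remote
}
print(recommend(repo))
# ['Playwright MCP', 'PostgreSQL MCP', 'GitHub MCP', 'Sentry MCP', 'Docker MCP']
```

Keeping the rules as data means a new table row usually becomes one new tuple.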
