# Plugin Recommendations

Plugins are installable collections of skills, commands, agents, and hooks. Install one with `/plugin install <plugin-name>`.

**Note**: The plugins listed here come from the official repository. Use web search to find additional community plugins.

---

## Official Plugins

### Development & Code Quality

| Plugin | Best For | Key Features |
|--------|----------|--------------|
| **plugin-dev** | Building Claude Code plugins | Skills for creating skills, hooks, commands, and agents |
| **pr-review-toolkit** | PR review workflows | Specialized review agents (code, tests, types) |
| **code-review** | Automated code review | Multi-agent review with confidence scoring |
| **code-simplifier** | Code refactoring | Simplify code while preserving functionality |
| **feature-dev** | Feature development | End-to-end feature workflow with agents |

### Git & Workflow

| Plugin | Best For | Key Features |
|--------|----------|--------------|
| **commit-commands** | Git workflows | `/commit` and `/commit-push-pr` commands |
| **hookify** | Automation rules | Create hooks from conversation patterns |

### Frontend

| Plugin | Best For | Key Features |
|--------|----------|--------------|
| **frontend-design** | UI development | Production-grade UI that avoids generic aesthetics |

### Learning & Guidance

| Plugin | Best For | Key Features |
|--------|----------|--------------|
| **explanatory-output-style** | Learning | Educational insights about code choices |
| **learning-output-style** | Interactive learning | Requests contributions at decision points |
| **security-guidance** | Security awareness | Warns about security issues when editing |

### Language Servers (LSP)

| Plugin | Language |
|--------|----------|
| **typescript-lsp** | TypeScript/JavaScript |
| **pyright-lsp** | Python |
| **gopls-lsp** | Go |
| **rust-analyzer-lsp** | Rust |
| **clangd-lsp** | C/C++ |
| **jdtls-lsp** | Java |
| **kotlin-lsp** | Kotlin |
| **swift-lsp** | Swift |
| **csharp-lsp** | C# |
| **php-lsp** | PHP |
| **lua-lsp** | Lua |
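
One way to apply this table is to pick the plugin from a source file's extension. The following is a minimal sketch: `lsp_plugin_for` is a hypothetical helper (not a Claude Code command), and the extension lists are assumptions based on common naming conventions. Only the plugin names come from the table.

```bash
# Hypothetical helper: print the LSP plugin matching a file name.
# Assumption: the extension lists are illustrative, not exhaustive.
lsp_plugin_for() {
  case "$1" in
    *.ts|*.tsx|*.js|*.jsx)    echo "typescript-lsp" ;;
    *.py)                     echo "pyright-lsp" ;;
    *.go)                     echo "gopls-lsp" ;;
    *.rs)                     echo "rust-analyzer-lsp" ;;
    *.c|*.h|*.cc|*.cpp|*.hpp) echo "clangd-lsp" ;;
    *.java)                   echo "jdtls-lsp" ;;
    *.kt|*.kts)               echo "kotlin-lsp" ;;
    *.swift)                  echo "swift-lsp" ;;
    *.cs)                     echo "csharp-lsp" ;;
    *.php)                    echo "php-lsp" ;;
    *.lua)                    echo "lua-lsp" ;;
    *)                        return 1 ;;  # no listed plugin for this file
  esac
}

# Example with a hypothetical path
lsp_plugin_for src/main.rs  # prints "rust-analyzer-lsp"
```

Returning a non-zero status for unknown extensions lets a caller skip files such as `README.md` without special-casing them.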

---

## Quick Reference: Codebase → Plugin

| Codebase Signal | Recommended Plugin |
|-----------------|-------------------|
| Building plugins | plugin-dev |
| PR-based workflow | pr-review-toolkit |
| Git commits | commit-commands |
| React/Vue/Angular | frontend-design |
| Need for automation rules | hookify |
| TypeScript project | typescript-lsp |
| Python project | pyright-lsp |
| Go project | gopls-lsp |
| Security-sensitive code | security-guidance |
| Learning/onboarding | explanatory-output-style |
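
Several of these signals can be approximated by checking for marker files in the project root. This is a minimal sketch, assuming the marker files shown (`.git`, `package.json`, `tsconfig.json`, `pyproject.toml`, `requirements.txt`, `go.mod`) are reasonable proxies for each signal. `recommend_plugins` is a hypothetical helper, not part of Claude Code.

```bash
# Hypothetical helper: print one recommended plugin per line for a project directory.
# Assumption: each marker file is a heuristic stand-in for a signal in the table.
recommend_plugins() {
  dir="$1"

  # Git commits (.git is a directory normally, a file in worktrees)
  if [ -e "$dir/.git" ]; then echo "commit-commands"; fi

  # React/Vue/Angular appearing as a key in package.json
  if [ -f "$dir/package.json" ] &&
     grep -Eq '"(react|vue|@angular/core)"[[:space:]]*:' "$dir/package.json"; then
    echo "frontend-design"
  fi

  # TypeScript project
  if [ -f "$dir/tsconfig.json" ]; then echo "typescript-lsp"; fi

  # Python project
  if [ -f "$dir/pyproject.toml" ] || [ -f "$dir/requirements.txt" ]; then
    echo "pyright-lsp"
  fi

  # Go project
  if [ -f "$dir/go.mod" ]; then echo "gopls-lsp"; fi
}

# Print (do not run) an install command for each match in the current directory
recommend_plugins . | sed 's|^|/plugin install |'
```

Signals such as a PR-based workflow, a need for automation rules, security sensitivity, or onboarding depend on how the team works, so they are usually better confirmed with the user than inferred from files.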

---

## Plugin Management

These are slash commands: enter them inside a Claude Code session, not in a system shell.

```bash
# Install a plugin
/plugin install <plugin-name>

# List installed plugins
/plugin list

# View plugin details
/plugin info <plugin-name>
```

---

## When to Recommend Plugins

**Recommend installing a plugin when:**

- The user wants Claude Code automations from Anthropic's official repository or another shared marketplace
- The user needs multiple related capabilities
- The team wants standardized workflows
- The user is setting up Claude Code for the first time