# Skills Recommendations

Skills are packaged expertise: workflows, reference materials, and best practices. Create them in `.claude/skills/<name>/SKILL.md`. Claude can invoke a skill automatically when it is relevant, and users can invoke one directly with `/skill-name`.

Some pre-built skills are available through official plugins (install via `/plugin install`).

**Note**: The skills listed here are common patterns, not an exhaustive list. Use web search to find skill ideas specific to the codebase's tools and frameworks.

---

## Available from Official Plugins

### Plugin Development (plugin-dev)

| Skill | Best For |
|-------|----------|
| **skill-development** | Creating new skills with proper structure |
| **hook-development** | Building hooks for automation |
| **command-development** | Creating slash commands |
| **agent-development** | Building specialized subagents |
| **mcp-integration** | Integrating MCP servers into plugins |
| **plugin-structure** | Understanding plugin architecture |

### Git Workflows (commit-commands)

| Skill | Best For |
|-------|----------|
| **commit** | Creating git commits with proper messages |
| **commit-push-pr** | Full commit, push, and PR workflow |

### Frontend (frontend-design)

| Skill | Best For |
|-------|----------|
| **frontend-design** | Creating polished UI components |

**Value**: Creates distinctive, high-quality UI instead of generic AI aesthetics.

### Automation Rules (hookify)

| Skill | Best For |
|-------|----------|
| **writing-rules** | Creating hookify rules for automation |

### Feature Development (feature-dev)

| Skill | Best For |
|-------|----------|
| **feature-dev** | End-to-end feature development workflow |

---

## Quick Reference: Official Plugin Skills

| Codebase Signal | Skill | Plugin |
|-----------------|-------|--------|
| Building plugins | skill-development | plugin-dev |
| Git commits | commit | commit-commands |
| React/Vue/Angular | frontend-design | frontend-design |
| Automation rules | writing-rules | hookify |
| Feature planning | feature-dev | feature-dev |

---

## Custom Project Skills

Create project-specific skills in `.claude/skills/<name>/SKILL.md`.

### Skill Structure

```
.claude/skills/
└── my-skill/
    ├── SKILL.md           # Main instructions (required)
    ├── template.yaml      # Template to apply
    ├── scripts/
    │   └── validate.sh    # Script to run
    └── examples/          # Reference examples
```
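
As a minimal sketch, this layout can be scaffolded from the shell. The `new_skill` function and the stub text it writes are illustrative assumptions, not part of Claude Code; only `SKILL.md` is required.

```bash
#!/bin/bash
# Hypothetical helper: create <root>/.claude/skills/<name>/ with a stub SKILL.md.
new_skill() {
  local dir="$1/.claude/skills/$2"

  # Refuse to overwrite an existing skill.
  if [ -e "$dir/SKILL.md" ]; then
    echo "Skill already exists: $dir" >&2
    return 1
  fi

  # scripts/ and examples/ are optional supporting directories.
  mkdir -p "$dir/scripts" "$dir/examples"
  cat > "$dir/SKILL.md" <<EOF
---
name: $2
description: What this skill does and when to use it
---

Instructions go here.
EOF
}

# Demo in a throwaway directory.
demo_root=$(mktemp -d)
new_skill "$demo_root" my-skill
```

Pass `.` as the first argument to scaffold inside the current project.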

### Frontmatter Reference

```yaml
---
name: skill-name
description: What this skill does and when to use it
disable-model-invocation: true  # Only user can invoke (for side effects)
user-invocable: false           # Only Claude can invoke (for background knowledge)
allowed-tools: Read, Grep, Glob # Restrict tool access
context: fork                   # Run in isolated subagent
agent: Explore                  # Which agent type when forked
---
```

### Invocation Control

| Setting | User | Claude | Use for |
|---------|------|--------|---------|
| (default) | ✓ | ✓ | General-purpose skills |
| `disable-model-invocation: true` | ✓ | ✗ | Side effects (deploy, send) |
| `user-invocable: false` | ✗ | ✓ | Background knowledge |
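
The table can be read as two switches. A minimal sketch for auditing a `SKILL.md`, assuming flat `key: value` frontmatter; `frontmatter_value` and `who_can_invoke` are hypothetical helpers, not how Claude Code parses the file.

```bash
#!/bin/bash
# Hypothetical helper: print one top-level frontmatter value.
# Assumption: flat "key: value" lines between the first two "---" fences.
frontmatter_value() {
  awk -v key="$2" '
    /^---[ \t]*$/ { fences++; if (fences == 2) exit; next }
    fences == 1 && index($0, key ":") == 1 {
      value = substr($0, length(key) + 2)
      sub(/[ \t]+#.*$/, "", value)         # drop a trailing comment
      gsub(/^[ \t]+|[ \t]+$/, "", value)   # trim whitespace
      print value
      exit
    }
  ' "$1"
}

# Hypothetical helper: both parties can invoke unless a field opts them out.
who_can_invoke() {
  local user=yes claude=yes
  if [ "$(frontmatter_value "$1" user-invocable)" = "false" ]; then user=no; fi
  if [ "$(frontmatter_value "$1" disable-model-invocation)" = "true" ]; then claude=no; fi
  echo "user=$user claude=$claude"
}

skill=$(mktemp)
printf '%s\n' '---' 'name: deploy' 'disable-model-invocation: true' '---' > "$skill"
who_can_invoke "$skill"   # prints "user=yes claude=no"
```

A result of `user=no claude=no` flags a skill that sets both fields.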

---

## Custom Skill Examples

### API Documentation with OpenAPI Template

Apply a YAML template to generate consistent API docs:

```
.claude/skills/api-doc/
├── SKILL.md
└── openapi-template.yaml
```

**SKILL.md:**
```yaml
---
name: api-doc
description: Generate OpenAPI documentation for an endpoint. Use when documenting API routes.
---

Generate OpenAPI documentation for the endpoint at $ARGUMENTS.

Use the template in [openapi-template.yaml](openapi-template.yaml) as the structure.

1. Read the endpoint code
2. Extract path, method, parameters, request/response schemas
3. Fill in the template with actual values
4. Output the completed YAML
```

**openapi-template.yaml:**
```yaml
paths:
  /{path}:
    {method}:
      summary: ""
      description: ""
      parameters: []
      requestBody:
        content:
          application/json:
            schema: {}
      responses:
        "200":
          description: ""
          content:
            application/json:
              schema: {}
```
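
The `{path}` and `{method}` placeholders are plain text substitutions. A minimal sketch of that part of step 3, assuming the route contains no `|`, `&`, or backslash; `fill_openapi_template` is a hypothetical name.

```bash
#!/bin/bash
# Hypothetical helper: fill {path} and {method} in a template and print the result.
# Assumption: the route has no characters special to the sed replacement (| & \).
fill_openapi_template() {
  local route method
  route="${2#/}"   # the template already supplies the leading slash
  method=$(printf '%s' "$3" | tr '[:upper:]' '[:lower:]')   # OpenAPI method keys are lowercase
  sed -e "s|{path}|$route|" -e "s|{method}|$method|" "$1"
}

# Demo with a shortened copy of the template.
template=$(mktemp)
printf '%s\n' 'paths:' '  /{path}:' '    {method}:' '      summary: ""' > "$template"
fill_openapi_template "$template" '/users/{id}' GET
```

The remaining fields (summary, parameters, schemas) require reading the endpoint code, which is the part the skill leaves to Claude.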

---

### Database Migration Generator with Script

Generate and validate migrations using a bundled script:

```
.claude/skills/create-migration/
├── SKILL.md
└── scripts/
    └── validate-migration.sh
```

**SKILL.md:**
```yaml
---
name: create-migration
description: Create a database migration file
disable-model-invocation: true
allowed-tools: Read, Write, Bash
---

Create a migration for: $ARGUMENTS

1. Generate migration file in `migrations/` with timestamp prefix
2. Include up and down functions
3. Run validation: `bash ~/.claude/skills/create-migration/scripts/validate-migration.sh`
4. Report any issues found
```

**scripts/validate-migration.sh:**
```bash
#!/bin/bash
# Validate migration syntax
npx prisma validate 2>&1 || echo "Validation failed"
```
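
Steps 1 and 2 can be sketched as follows. The `new_migration` helper, the UTC timestamp format, and the TypeScript `up`/`down` stubs are assumptions; match them to whatever the project's migration tool expects.

```bash
#!/bin/bash
# Hypothetical helper: write <dir>/<timestamp>_<slug>.ts and print its path.
new_migration() {
  local dir slug file
  dir="$1"
  shift

  # Lowercase the description and collapse non-alphanumeric runs to "_".
  slug=$(printf '%s\n' "$*" | tr '[:upper:]' '[:lower:]' |
    sed -e 's/[^a-z0-9][^a-z0-9]*/_/g' -e 's/^_//' -e 's/_$//')

  # Assumption: a UTC YYYYMMDDHHMMSS prefix, which sorts chronologically.
  file="$dir/$(date -u +%Y%m%d%H%M%S)_$slug.ts"

  mkdir -p "$dir"
  cat > "$file" <<'EOF'
export async function up(): Promise<void> {
  // Apply the change
}

export async function down(): Promise<void> {
  // Revert the change
}
EOF
  echo "$file"
}

migration=$(new_migration "$(mktemp -d)/migrations" "Add users table")
echo "$migration"
```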

---

### Test Generator with Examples

Generate tests following project patterns:

```
.claude/skills/gen-test/
├── SKILL.md
└── examples/
    ├── unit-test.ts
    └── integration-test.ts
```

**SKILL.md:**
```yaml
---
name: gen-test
description: Generate tests for a file following project conventions
disable-model-invocation: true
---

Generate tests for: $ARGUMENTS

Reference these examples for the expected patterns:
- Unit tests: [examples/unit-test.ts](examples/unit-test.ts)
- Integration tests: [examples/integration-test.ts](examples/integration-test.ts)

1. Analyze the source file
2. Identify functions/methods to test
3. Generate tests matching project conventions
4. Place in appropriate test directory
```
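
Steps 2 and 4 are partly mechanical. A rough sketch, assuming `export function` declarations that start at the beginning of a line and a `src/` to `tests/` mirror layout; both helper names are hypothetical.

```bash
#!/bin/bash
# Hypothetical helper: list named, exported function declarations.
# A regex heuristic: it misses arrow functions, class methods, and re-exports.
list_exported_functions() {
  sed -n -E 's/^export (default )?(async )?function +([A-Za-z_$][A-Za-z0-9_$]*).*/\3/p' "$1"
}

# Hypothetical helper. Assumption: tests/ mirrors src/ and uses a .test.ts suffix.
test_path_for() {
  local rel="${1#src/}"
  echo "tests/${rel%.ts}.test.ts"
}

source_file=$(mktemp)
printf '%s\n' \
  'export function add(a: number, b: number) { return a + b; }' \
  'function helper() {}' \
  'export async function load(id: string) {}' > "$source_file"

list_exported_functions "$source_file"   # prints "add" and "load"
test_path_for src/utils/math.ts          # prints "tests/utils/math.test.ts"
```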

---

### Component Generator with Template

Scaffold new components from a template:

```
.claude/skills/new-component/
├── SKILL.md
└── templates/
    ├── component.tsx.template
    ├── component.test.tsx.template
    └── component.stories.tsx.template
```

**SKILL.md:**
```yaml
---
name: new-component
description: Scaffold a new React component with tests and stories
disable-model-invocation: true
---

Create component: $ARGUMENTS

Use templates in [templates/](templates/) directory:
1. Generate component from component.tsx.template
2. Generate tests from component.test.tsx.template
3. Generate Storybook story from component.stories.tsx.template

Replace {{ComponentName}} with the PascalCase name.
Replace {{component-name}} with the kebab-case name.
```
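
The two placeholder rules can be sketched as a small renderer. The helper names and the one-line template are illustrative assumptions, and the input is assumed to be an alphanumeric PascalCase or kebab-case name.

```bash
#!/bin/bash
# Hypothetical helper: insert "-" at each lower-to-upper boundary, then lowercase.
to_kebab() {
  printf '%s\n' "$1" |
    sed -E 's/([[:lower:][:digit:]])([[:upper:]])/\1-\2/g' |
    tr '[:upper:]' '[:lower:]'
}

# Hypothetical helper: capitalize each "-"-separated word and join them.
to_pascal() {
  printf '%s\n' "$1" |
    awk -F- '{ for (i = 1; i <= NF; i++) printf "%s%s", toupper(substr($i, 1, 1)), substr($i, 2); print "" }'
}

# Hypothetical helper: print a template with both placeholders replaced.
render_template() {
  local kebab pascal
  kebab=$(to_kebab "$2")
  pascal=$(to_pascal "$kebab")
  sed -e "s/{{ComponentName}}/$pascal/g" -e "s/{{component-name}}/$kebab/g" "$1"
}

template=$(mktemp)
echo 'export const {{ComponentName}} = () => <div className="{{component-name}}" />;' > "$template"
render_template "$template" UserCard
```

Normalizing to kebab-case first lets `UserCard` and `user-card` render identically. Runs of capitals such as `APIKey` are not split by this heuristic.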

---

### PR Review with Checklist

Review PRs against a project-specific checklist:

```
.claude/skills/pr-check/
├── SKILL.md
└── checklist.md
```

**SKILL.md:**
```yaml
---
name: pr-check
description: Review PR against project checklist
disable-model-invocation: true
context: fork
---

## PR Context
- Diff: !`gh pr diff`
- Description: !`gh pr view`

Review against [checklist.md](checklist.md).

For each item, mark ✅ or ❌ with explanation.
```

**checklist.md:**
```markdown
## PR Checklist

- [ ] Tests added for new functionality
- [ ] No console.log statements
- [ ] Error handling includes user-facing messages
- [ ] API changes are backwards compatible
- [ ] Database migrations are reversible
```
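
Some checklist items can be checked mechanically before Claude reviews the rest. A minimal sketch for the `console.log` item, assuming a unified diff on stdin; `added_console_logs` is a hypothetical helper.

```bash
#!/bin/bash
# Hypothetical helper: print added diff lines that contain console.log.
# Added lines start with "+"; "+++" lines are file headers and are skipped.
added_console_logs() {
  awk '/^\+/ && !/^\+\+\+/ && index($0, "console.log")'
}

# Demo: only the added line is printed, not the removed one.
added_console_logs <<'EOF'
+++ b/src/app.ts
-console.log("old");
+console.log("new");
+const ready = true;
EOF
```

Against a real PR, run `gh pr diff | added_console_logs`; empty output means the item passes.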

---

### Release Notes Generator

Generate release notes from git history:

**SKILL.md:**
```yaml
---
name: release-notes
description: Generate release notes from commits since last tag
disable-model-invocation: true
---

## Recent Changes
- Commits since last tag: !`git log $(git describe --tags --abbrev=0)..HEAD --oneline`
- Last tag: !`git describe --tags --abbrev=0`

Generate release notes:
1. Group commits by type (feat, fix, docs, etc.)
2. Write user-friendly descriptions
3. Highlight breaking changes
4. Format as markdown
```
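
Steps 1 and 3 can be sketched with `sed`, assuming commit subjects follow the Conventional Commits form `type(scope)!: subject`, where `!` marks a breaking change. The `group_commits` helper and the sample commits are hypothetical.

```bash
#!/bin/bash
# Hypothetical helper: read "git log --oneline" output on stdin and group it.
# Assumption: subjects use the Conventional Commits "type(scope)!: subject" form.
group_commits() {
  local input lines kind
  input=$(cat)

  # Any type followed by "!" is a breaking change; list those first.
  lines=$(printf '%s\n' "$input" |
    sed -n -E 's/^[0-9a-f]+ [a-z]+(\([^)]*\))?!: (.*)/- \2/p')
  if [ -n "$lines" ]; then printf '## Breaking changes\n%s\n' "$lines"; fi

  # One section per listed type; commits of other types get no section.
  for kind in feat fix docs; do
    lines=$(printf '%s\n' "$input" |
      sed -n -E 's/^[0-9a-f]+ '"$kind"'(\([^)]*\))?!?: (.*)/- \2/p')
    if [ -n "$lines" ]; then printf '## %s\n%s\n' "$kind" "$lines"; fi
  done
}

group_commits <<'EOF'
a1b2c3d feat(api)!: drop v1 routes
b2c3d4e fix: handle empty input
c3d4e5f feat: add export
EOF
```

In a repository with at least one tag, pipe in `git log $(git describe --tags --abbrev=0)..HEAD --oneline`. Rewriting subjects into user-friendly descriptions is left to Claude.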

---

### Project Conventions (Claude-only)

Background knowledge that Claude applies automatically:

**SKILL.md:**
```yaml
---
name: project-conventions
description: Code style and patterns for this project. Apply when writing or reviewing code.
user-invocable: false
---

## Naming Conventions
- React components: PascalCase
- Utilities: camelCase
- Constants: UPPER_SNAKE_CASE
- Files: kebab-case

## Patterns
- Use `Result<T, E>` for fallible operations, not exceptions
- Prefer composition over inheritance
- All API responses use `{ data, error, meta }` shape

## Forbidden
- No `any` types
- No `console.log` in production code
- No synchronous file I/O
```
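
A few of these conventions can be spot-checked with regular expressions. A rough sketch, not a replacement for a linter; the helper names and patterns are assumptions.

```bash
#!/bin/bash
# Hypothetical helper: succeed if the file name (before the first dot) is kebab-case.
is_kebab_case() {
  local base
  base=$(basename "$1")
  printf '%s\n' "${base%%.*}" | LC_ALL=C grep -Eq '^[a-z0-9]+(-[a-z0-9]+)*$'
}

# Hypothetical helper: print numbered lines matching a forbidden pattern.
# Heuristics: console.log, ": any" annotations, and calls whose name ends in "Sync".
find_forbidden() {
  grep -nE 'console\.log|:[[:space:]]*any([^A-Za-z0-9_]|$)|[A-Za-z]Sync\(' "$1" || true
}

sample=$(mktemp)
printf '%s\n' 'let a: any = 1;' 'let b: string = "";' 'fs.readFileSync(path);' > "$sample"
find_forbidden "$sample"   # reports lines 1 and 3
```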

---

### Environment Setup

Onboard new developers with a setup script:

```
.claude/skills/setup-dev/
├── SKILL.md
└── scripts/
    └── check-prerequisites.sh
```

**SKILL.md:**
```yaml
---
name: setup-dev
description: Set up development environment for new contributors
disable-model-invocation: true
---

Set up development environment:

1. Check prerequisites: `bash scripts/check-prerequisites.sh`
2. Install dependencies: `npm install`
3. Copy environment template: `cp .env.example .env`
4. Set up database: `npm run db:setup`
5. Verify setup: `npm test`

Report any issues encountered.
```
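
One possible shape for `scripts/check-prerequisites.sh`, assuming the prerequisites are simply commands that must be on `PATH`. The `check_prerequisites` function is hypothetical.

```bash
#!/bin/bash
# Hypothetical helper: report each tool and return non-zero if any is missing.
check_prerequisites() {
  local tool missing=0
  for tool in "$@"; do
    # command -v succeeds only if the name resolves to something runnable.
    if command -v "$tool" >/dev/null 2>&1; then
      echo "ok: $tool"
    else
      echo "missing: $tool" >&2
      missing=1
    fi
  done
  return "$missing"
}

# Demo with a tool that every POSIX system has.
check_prerequisites sh   # prints "ok: sh"
```

For the npm-based steps in this skill, make the last line `check_prerequisites node npm` so the function's status becomes the script's exit code.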

---

## Argument Patterns

| Pattern | Meaning | Example |
|---------|---------|---------|
| `$ARGUMENTS` | All arguments as a single string | `/deploy staging` → "staging" |

If the skill content does not contain `$ARGUMENTS`, the arguments are appended to it as `ARGUMENTS: <value>`.
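
A small emulation shows both cases. This is a sketch of the described behavior, not Claude Code's implementation; `apply_arguments` is hypothetical.

```bash
#!/bin/bash
# Hypothetical helper: substitute $ARGUMENTS, or append the value if it is absent.
apply_arguments() {
  local body="$1" args="$2" token='$ARGUMENTS' out=""

  case "$body" in
    *"$token"*) ;;   # placeholder present: fall through to the loop
    *)
      printf '%s\nARGUMENTS: %s\n' "$body" "$args"
      return
      ;;
  esac

  # Replace every occurrence literally, left to right.
  while :; do
    case "$body" in
      *"$token"*)
        out="$out${body%%"$token"*}$args"
        body="${body#*"$token"}"
        ;;
      *) break ;;
    esac
  done
  printf '%s\n' "$out$body"
}

apply_arguments 'Deploy to $ARGUMENTS' staging   # prints "Deploy to staging"
apply_arguments 'Deploy the app' staging         # ends with "ARGUMENTS: staging"
```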

## Dynamic Context Injection

Use `` !`command` `` to inject live data before the skill runs:

```markdown
## Current State
- Branch: !`git branch --show-current`
- Status: !`git status --short`
```

The command output replaces the placeholder before Claude sees the skill content.
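
A minimal emulation of this preprocessing step, useful for previewing what Claude would receive. It is a sketch rather than Claude Code's implementation: `expand_injections` is hypothetical and assumes each placeholder fits on one line with no nested backticks.

```bash
#!/bin/bash
# Hypothetical helper: run each placeholder command and splice in its stdout.
# Assumption: placeholders are single-line and contain no nested backticks.
expand_injections() {
  local open='!`' close='`' line out rest cmd
  while IFS= read -r line || [ -n "$line" ]; do
    out=""
    while :; do
      case "$line" in
        *"$open"*"$close"*)
          out="$out${line%%"$open"*}"   # text before the placeholder
          rest=${line#*"$open"}
          cmd=${rest%%"$close"*}        # command between the delimiters
          line=${rest#*"$close"}        # text still to be scanned
          # Detach stdin so the command cannot consume the remaining input.
          out="$out$(sh -c "$cmd" </dev/null)"
          ;;
        *) break ;;
      esac
    done
    printf '%s\n' "$out$line"
  done
}

printf '%s\n' '- Greeting: !`echo hello`' | expand_injections   # prints "- Greeting: hello"
```

This helper executes whatever commands the input contains, so run it only on skill files you trust.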
