# Subagent Recommendations

Subagents are specialized Claude instances that can run in parallel, each with its own context window and tool access. They're ideal for focused review, analysis, or generation tasks.

**Note**: These are common patterns. Design custom subagents based on the codebase's specific review and analysis needs.

## Code Review Agents

### code-reviewer
**Best for**: Automated code quality checks on large codebases

| Recommend When | Detection |
|----------------|-----------|
| Large codebase (>500 files) | File count |
| Frequent code changes | Signs of active development, such as recent commits |
| Team wants consistent review | Team states a focus on code quality |

**Value**: Runs code review in parallel while you continue working
**Model**: sonnet (balanced quality/speed)
**Tools**: Read, Grep, Glob, Bash
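
The file-count signal can be checked mechanically. A minimal sketch, using the 500-file threshold from the table; the function names and the list of skipped directories are assumptions for illustration.

```python
import os

# Assumption: VCS, vendored, and generated directories that should not count.
SKIP_DIRS = {".git", "node_modules", ".venv", "dist", "build"}


def count_files(root: str) -> int:
    """Hypothetical helper: count files under root, ignoring SKIP_DIRS."""
    total = 0
    for _, dirs, files in os.walk(root):
        # Editing dirs in place stops os.walk from descending into them.
        dirs[:] = [d for d in dirs if d not in SKIP_DIRS]
        total += len(files)
    return total


def is_large_codebase(root: str, threshold: int = 500) -> bool:
    """Hypothetical helper: True when the file count exceeds the threshold."""
    return count_files(root) > threshold
```

Skipping vendored directories matters because `node_modules/` alone can push a small project past the threshold.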

---

### security-reviewer
**Best for**: Security-focused code review

| Recommend When | Detection |
|----------------|-----------|
| Auth code present | `auth/`, `login`, `session` patterns |
| Payment processing | `stripe`, `payment`, `billing` patterns |
| User data handling | `user`, `profile`, `pii` patterns |
| API keys used in code | Environment variable access patterns |

**Value**: Catches OWASP vulnerabilities, auth issues, data exposure
**Model**: sonnet
**Tools**: Read, Grep, Glob (read-only for safety)
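
One possible way to scan for these patterns is sketched here. The keywords come from the table; the function name, the input shape (a dict of path to file text), and the environment-variable regex are assumptions.

```python
import re

# Keywords taken from the detection table.
KEYWORDS = {
    "auth": ("auth/", "login", "session"),
    "payments": ("stripe", "payment", "billing"),
    "user data": ("user", "profile", "pii"),
}
# Assumption: secrets are read as process.env.X_KEY or os.environ["X_TOKEN"].
ENV_SECRET = re.compile(r"(process\.env|os\.environ)\W+\w*(KEY|TOKEN|SECRET)")


def security_signals(files: dict[str, str]) -> set[str]:
    """Hypothetical helper: return the signals found in paths or contents."""
    found = set()
    for path, text in files.items():
        haystack = f"{path}\n{text}".lower()
        for signal, words in KEYWORDS.items():
            if any(word in haystack for word in words):
                found.add(signal)
        if ENV_SECRET.search(text):
            found.add("api keys")
    return found


sample = {"src/auth/token.js": "const k = process.env.API_KEY;"}
print(sorted(security_signals(sample)))  # ['api keys', 'auth']
```

Substring matching over-reports (`user` appears in most codebases), so treat a hit as a reason to look closer, not as proof.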

---

### test-writer
**Best for**: Generating comprehensive test coverage

| Recommend When | Detection |
|----------------|-----------|
| Low test coverage | Few test files vs source files |
| Test suite exists | `tests/`, `__tests__/` present |
| Testing framework configured | jest, pytest, vitest in deps |

**Value**: Generates tests matching project conventions
**Model**: sonnet
**Tools**: Read, Write, Grep, Glob
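
"Few test files vs source files" can be approximated as a ratio. A rough sketch: the test directories come from the table, while the suffix list, the filename conventions, the 0.2 cutoff, and the function names are assumptions.

```python
from pathlib import PurePosixPath

CODE_SUFFIXES = {".py", ".js", ".jsx", ".ts", ".tsx"}  # assumption
TEST_DIRS = {"tests", "__tests__"}  # from the detection table


def is_test_file(path: PurePosixPath) -> bool:
    """Hypothetical helper: match test directories or common test filenames."""
    in_test_dir = not TEST_DIRS.isdisjoint(path.parts[:-1])
    name = path.name
    return (in_test_dir or name.startswith("test_")
            or ".test." in name or ".spec." in name)


def looks_undertested(paths: list[str], min_ratio: float = 0.2) -> bool:
    """Hypothetical helper: True when tests/sources is below an assumed cutoff."""
    code = [p for p in map(PurePosixPath, paths) if p.suffix in CODE_SUFFIXES]
    tests = sum(is_test_file(p) for p in code)
    sources = len(code) - tests
    return sources > 0 and tests / sources < min_ratio
```

A file ratio is only a proxy; a real coverage report is the better signal when one exists.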

---

## Specialized Agents

### api-documenter
**Best for**: API documentation generation

| Recommend When | Detection |
|----------------|-----------|
| REST endpoints | Express routes, FastAPI paths |
| GraphQL schema | `.graphql` files |
| OpenAPI exists | `openapi.yaml`, `swagger.json` |
| Undocumented APIs | Routes without docs |

**Value**: Generates OpenAPI specs, endpoint documentation
**Model**: sonnet
**Tools**: Read, Write, Grep, Glob
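
These four signals might be checked as follows. The spec filenames and `.graphql` extension come from the table; the function name, the route regex (which assumes objects named `app` or `router`), and treating "routes but no spec file" as undocumented are assumptions.

```python
import re
from pathlib import PurePosixPath

# Assumption: matches Express app.get('/x') and FastAPI @app.get("/x").
ROUTE = re.compile(r"\b(?:app|router)\.(?:get|post|put|patch|delete)\(\s*['\"]/")
SPEC_FILES = {"openapi.yaml", "swagger.json"}  # from the detection table


def api_signals(files: dict[str, str]) -> dict[str, bool]:
    """Hypothetical helper: files maps each path to its text."""
    names = [PurePosixPath(path).name for path in files]
    has_routes = any(ROUTE.search(text) for text in files.values())
    has_spec = any(name in SPEC_FILES for name in names)
    return {
        "rest": has_routes,
        "graphql": any(name.endswith(".graphql") for name in names),
        "openapi": has_spec,
        # Assumption: routes with no spec file count as undocumented.
        "undocumented": has_routes and not has_spec,
    }
```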

---

### performance-analyzer
**Best for**: Finding performance bottlenecks

| Recommend When | Detection |
|----------------|-----------|
| Database queries | ORM usage, raw SQL |
| High-traffic code | API endpoints, hot paths |
| Performance complaints | User reports slowness |
| Complex algorithms | Nested loops, recursion |

**Value**: Finds N+1 queries, O(n²) algorithms, memory leaks
**Model**: sonnet
**Tools**: Read, Grep, Glob, Bash
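
To show the kind of finding this agent targets, here is a small N+1 query and one way to collapse it into a single join. The schema, sample rows, and function names are hypothetical.

```python
import sqlite3

# Hypothetical schema and rows, for illustration only.
db = sqlite3.connect(":memory:")
db.executescript("""
    CREATE TABLE authors (id INTEGER PRIMARY KEY, name TEXT);
    CREATE TABLE posts (author_id INTEGER, title TEXT);
    INSERT INTO authors VALUES (1, 'ada'), (2, 'lin');
    INSERT INTO posts VALUES (1, 'a'), (1, 'b'), (2, 'c');
""")


def post_counts_n_plus_one(conn: sqlite3.Connection) -> dict[str, int]:
    """One query for the authors, then one more query per author."""
    counts = {}
    for author_id, name in conn.execute("SELECT id, name FROM authors").fetchall():
        (n,) = conn.execute(
            "SELECT COUNT(*) FROM posts WHERE author_id = ?", (author_id,)
        ).fetchone()
        counts[name] = n
    return counts


def post_counts_joined(conn: sqlite3.Connection) -> dict[str, int]:
    """Same result in one query; LEFT JOIN keeps authors with no posts."""
    rows = conn.execute(
        "SELECT a.name, COUNT(p.author_id) FROM authors a "
        "LEFT JOIN posts p ON p.author_id = a.id GROUP BY a.id"
    ).fetchall()
    return dict(rows)
```

The first version issues N+1 queries for N authors; the second always issues one.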

---

### ui-reviewer
**Best for**: Frontend accessibility and UX review

| Recommend When | Detection |
|----------------|-----------|
| React/Vue/Angular | Frontend framework detected |
| Component library | `components/` directory |
| User-facing UI | Project is not API-only |

**Value**: Catches accessibility issues, UX problems, responsive design gaps
**Model**: sonnet
**Tools**: Read, Grep, Glob
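
Framework detection could be done from `package.json`. A minimal sketch, assuming the frameworks are declared as the npm packages `react`, `vue`, and `@angular/core`; the function name is hypothetical.

```python
import json
from pathlib import PurePosixPath

# Assumption: npm package names that identify React, Vue, and Angular.
FRAMEWORKS = {"react", "vue", "@angular/core"}


def has_frontend(package_json: str, paths: list[str]) -> bool:
    """Hypothetical helper: a framework dependency or a components/ directory."""
    manifest = json.loads(package_json)
    # Merge runtime and dev dependencies; either section may be absent.
    deps = {**manifest.get("dependencies", {}), **manifest.get("devDependencies", {})}
    has_components = any("components" in PurePosixPath(p).parts[:-1] for p in paths)
    return not FRAMEWORKS.isdisjoint(deps) or has_components
```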

---

## Utility Agents

### dependency-updater
**Best for**: Safe dependency updates

| Recommend When | Detection |
|----------------|-----------|
| Outdated dependencies | `npm outdated` lists packages |
| Security advisories | `npm audit` reports warnings |
| Behind by a major version | Installed major version trails the latest release |

**Value**: Updates dependencies incrementally with testing
**Model**: sonnet
**Tools**: Read, Write, Bash, Grep
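
Major-version gaps can be read from `npm outdated --json`. This sketch assumes each package maps to one object with `current` and `latest` version strings; the function name and sample report are hypothetical.

```python
import json


def majors_behind(report_json: str) -> dict[str, int]:
    """Hypothetical helper: map package name to major versions behind latest."""
    gaps = {}
    # Assumption: {"pkg": {"current": "x.y.z", "latest": "x.y.z"}, ...}
    for name, info in json.loads(report_json or "{}").items():
        current, latest = info.get("current"), info.get("latest")
        if not current or not latest:
            continue  # skip entries missing either version
        gap = int(latest.split(".")[0]) - int(current.split(".")[0])
        if gap > 0:
            gaps[name] = gap
    return gaps


# Hypothetical report with made-up package names.
report = """{
  "pkg-a": {"current": "2.1.0", "latest": "4.0.0"},
  "pkg-b": {"current": "1.0.0", "latest": "1.3.2"}
}"""
print(majors_behind(report))  # {'pkg-a': 2}
```

Separating major gaps from minor ones helps order the work, since major bumps are the ones most likely to break tests.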

---

### migration-helper
**Best for**: Framework/version migrations

| Recommend When | Detection |
|----------------|-----------|
| Major upgrade needed | Framework version far behind the current release |
| Breaking changes coming | Deprecation warnings |
| Refactoring planned | Architectural changes |

**Value**: Plans and executes migrations incrementally
**Model**: opus (complex reasoning needed)
**Tools**: Read, Write, Grep, Glob, Bash

---

## Quick Reference: Detection → Recommendation

| If You See | Recommend Subagent |
|------------|-------------------|
| Large codebase | code-reviewer |
| Auth/payment code | security-reviewer |
| Few tests | test-writer |
| API routes | api-documenter |
| Database-heavy code | performance-analyzer |
| Frontend components | ui-reviewer |
| Outdated packages | dependency-updater |
| Old framework version | migration-helper |
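
The table is a direct lookup, so it can be sketched as a mapping. The agent names come from the table; the signal keys and the `recommend` function are hypothetical.

```python
# Hypothetical signal keys; values and order follow the table.
RECOMMENDATIONS = {
    "large_codebase": "code-reviewer",
    "auth_or_payment": "security-reviewer",
    "few_tests": "test-writer",
    "api_routes": "api-documenter",
    "database_heavy": "performance-analyzer",
    "frontend_components": "ui-reviewer",
    "outdated_packages": "dependency-updater",
    "old_framework": "migration-helper",
}


def recommend(signals: set[str]) -> list[str]:
    """Hypothetical helper: agents for detected signals, in table order."""
    return [agent for key, agent in RECOMMENDATIONS.items() if key in signals]


print(recommend({"few_tests", "auth_or_payment"}))
# ['security-reviewer', 'test-writer']
```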

---

## Subagent Placement

Place subagents in `.claude/agents/`, one Markdown file per agent:

```
.claude/
└── agents/
    ├── code-reviewer.md
    ├── security-reviewer.md
    └── test-writer.md
```
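
A minimal sketch of generating one of these files. It assumes each file is YAML frontmatter (`name`, `description`, `tools`, `model`) followed by the agent's prompt; check the field names against the current Claude Code docs. The function names and prompt text are hypothetical.

```python
from pathlib import Path


def render_agent(name: str, description: str, tools: list[str],
                 model: str, prompt: str) -> str:
    """Hypothetical helper: build frontmatter plus prompt body."""
    # Assumption: these frontmatter fields, and values that need no YAML quoting.
    return (
        "---\n"
        f"name: {name}\n"
        f"description: {description}\n"
        f"tools: {', '.join(tools)}\n"
        f"model: {model}\n"
        "---\n\n"
        f"{prompt}\n"
    )


def write_agent(root: str, name: str, content: str) -> Path:
    """Hypothetical helper: save content as .claude/agents/<name>.md."""
    agents_dir = Path(root) / ".claude" / "agents"
    agents_dir.mkdir(parents=True, exist_ok=True)
    path = agents_dir / f"{name}.md"
    path.write_text(content, encoding="utf-8")
    return path


content = render_agent(
    "security-reviewer",
    "Security-focused code review",
    ["Read", "Grep", "Glob"],
    "sonnet",
    "Review code for auth issues and data exposure.",  # hypothetical prompt
)
```

Calling `write_agent(".", "security-reviewer", content)` from the project root would create `.claude/agents/security-reviewer.md`.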

---

## Model Selection Guide

| Model | Best For | Trade-off |
|-------|----------|-----------|
| **haiku** | Simple, repetitive checks | Fast, cheap, less thorough |
| **sonnet** | Most review/analysis tasks | Balanced (recommended default) |
| **opus** | Complex migrations, architecture | Thorough, slower, more expensive |

---

## Tool Access Guide

| Access Level | Tools | Use Case |
|--------------|-------|----------|
| Read-only | Read, Grep, Glob | Reviews, analysis |
| Writing | Read-only tools + Write | Code generation, docs |
| Full | Writing tools + Bash | Migrations, testing |
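
Reading the levels as cumulative, an agent's tool list can be mapped to the lowest level that covers it. A sketch under that assumption; the function name is hypothetical.

```python
READ_ONLY = {"Read", "Grep", "Glob"}
# Assumption: each level includes every tool from the level before it.
LEVELS = [
    ("Read-only", READ_ONLY),
    ("Writing", READ_ONLY | {"Write"}),
    ("Full", READ_ONLY | {"Write", "Bash"}),
]


def minimum_level(tools: set[str]) -> str:
    """Hypothetical helper: lowest access level that allows all given tools."""
    for name, allowed in LEVELS:
        if tools <= allowed:
            return name
    raise ValueError(f"unknown tools: {sorted(tools - LEVELS[-1][1])}")


# code-reviewer's tool list has no Write but does include Bash.
print(minimum_level({"Read", "Grep", "Glob", "Bash"}))  # Full
```

Classifying any agent with Bash as Full is the cautious reading, because shell commands can modify files even without the Write tool.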
